---
name: binder-gauntlet
description: Validation and developability gauntlet for de novo designed protein binders and miniproteins against any protein target. Use this skill when designed binders are scored only by structure-predictor confidence (ipSAE, ipTM, pAE) and, before you rank, filter or finalise them, you must validate binding with independent re-prediction, pose agreement (DockQ) and controls, profile developability and sequence liabilities, check specificity and cross-reactivity, and write a validation dossier. Also use it at every selection round to steer a design campaign. Use when a user says "validate these binder designs", "run the gauntlet on these", "check developability" or "sequence liabilities", asks which designs should go to the lab, or asks for controls, a specificity panel or a validation dossier for designed binders.
compatibility: Method-only skill. Part B's sequence checks run with the bundled script (python3, standard library only). Structure-based checks use whatever structure predictors and python structure libraries (biopython, freesasa, DSSP) the session has. No network access and no model calls.
---

# Binder gauntlet: validate and profile designed binders before anyone orders DNA

A structure predictor's interface confidence is the field's standard first filter, and it is only that. This skill is the rest of the computational diligence a protein-engineering or pharma team expects to see next to a table of designed binders: (A) evidence, with controls, that the binding claim survives checks the design loop did not optimise against; (B) a developability profile of each design; (C) an honest dossier that says what was not checked. It is target-agnostic and tool-agnostic (use whatever predictors and utilities are installed), but it names common open tools and literature thresholds (see references/thresholds.md).

Budget it explicitly: time one complex prediction per predictor and multiply. A1 for 30 designs × 2 predictors × 3 seeds is 180 complex predictions, plus the monomer refolds and controls; A6–A9 on 10 leads roughly doubles that; Part B takes CPU-minutes.
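
The budget arithmetic can be sketched as follows, assuming predictions run one after another on a single GPU. The predictor names and per-prediction timings are hypothetical placeholders for the ones you measure.

```python
def a1_predictions(n_designs: int, n_predictors: int, n_seeds: int) -> int:
    """Number of A1 complex predictions: one per design, predictor and seed."""
    return n_designs * n_predictors * n_seeds


def a1_gpu_hours(n_designs: int, n_seeds: int, minutes: dict) -> float:
    """Serial GPU-hours for A1; `minutes` maps predictor -> minutes per prediction."""
    runs_per_predictor = n_designs * n_seeds
    return runs_per_predictor * sum(minutes.values()) / 60


# Hypothetical names and timings: replace with one timed run per predictor.
timings = {"predictor_a": 4.0, "predictor_b": 6.0}
n_runs = a1_predictions(30, len(timings), 3)  # 180
hours = a1_gpu_hours(30, 3, timings)          # 90 runs each x 10 min / 60 = 15.0
print(n_runs, hours)
```

The total leaves out monomer refolds and controls, so treat it as a floor.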

## Before you start

- **Script:** `${CLAUDE_SKILL_DIR}/scripts/sequence_profile.py` (standard library only) turns one or more sequences (a FASTA file, or `--seq`) into Part B's sequence-level table, one row per design, as CSV or `--json`: size, pI and net charge, GRAVY, A280 measurability, cysteines, liability motifs with their positions, hydrophobic and charged windows, and candidate protease sites. Run it on the shortlist every round instead of re-deriving the motif rules. On first use in a new environment, `python3 "${CLAUDE_SKILL_DIR}/scripts/sequence_profile.py" --self-test` should end with "self-test passed".
- **Where to write:** a working folder in the user's directory, for example `gauntlet/<target>/` with one sub-folder per round. Never write into the skill's folder.
- **References:** `references/thresholds.md` (where every pass mark comes from), `references/developability-checks.md` (how to compute each Part B item), `references/dossier-template.md` (Part C), `references/honest-limits.md` (the sentences to use).
- **On a cluster:** if GPU work is dispatched as Kubernetes or Slurm jobs rather than run in the session, submit every structure-prediction run in Part A (complex re-predictions, monomer refolds, co-folds and the controls) as a batch job, the same way the session submits its other GPU work. Part B, the superpositions and the write-up stay in the session.
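
A minimal sketch of the per-round folder setup: it writes the shortlist as a FASTA file for the script and refuses to write inside the skill's folder. The `round_NN` and `shortlist.fasta` names, the helper and the toy sequence are hypothetical.

```python
import tempfile
from pathlib import Path


def write_shortlist(base: Path, skill_dir: Path, target: str,
                    round_no: int, designs: dict) -> Path:
    """Write {name: sequence} to gauntlet/<target>/round_NN/shortlist.fasta."""
    # Hypothetical naming scheme: one zero-padded sub-folder per round.
    out = (base / "gauntlet" / target / f"round_{round_no:02d}").resolve()
    skill = skill_dir.resolve()
    if out == skill or skill in out.parents:
        raise ValueError("refusing to write inside the skill's folder")
    out.mkdir(parents=True, exist_ok=True)
    fasta = out / "shortlist.fasta"
    fasta.write_text("".join(f">{name}\n{seq}\n" for name, seq in designs.items()))
    return fasta


# Demo in a throwaway directory with a toy sequence.
with tempfile.TemporaryDirectory() as tmp:
    root = Path(tmp)
    path = write_shortlist(root / "work", root / "skill", "my_target", 1,
                           {"d1": "MKELAER"})
    folder_name, text = path.parent.name, path.read_text()
print(folder_name, repr(text))
```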

## Principles
1. **Independence.** A check only adds evidence if the design loop did not optimise against it. Prefer predictors, seeds and physics terms outside your objective; say which checks are and are not independent.
2. **Same pipeline for controls and designs.** Every validation protocol is first run on positive and negative controls; report their numbers beside the designs'. A pipeline that cannot separate a known binder from a scrambled sequence is not evidence.
3. **Not run ≠ passed.** Anything you did not check is listed as not checked, with the reason.
4. **Pass/fail only where the literature gives a threshold; otherwise report values against references.** There is no validated computational developability gauntlet for miniproteins (antibody rules such as the Therapeutic Antibody Profiler, TAP, do not transfer). Show descriptors, compare them to reference proteins if available, and do not invent cut-offs.
5. **Reject in the open.** Candidates dropped on this evidence are part of the deliverable, with the reason.
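
One way to make Principles 3 and 4 hard to violate is to give each result more than two states. A minimal sketch; the `record` helper, the status labels and the example values are hypothetical, while the pLDDT > 80 mark comes from A2.

```python
from dataclasses import dataclass
from typing import Callable, Optional


@dataclass(frozen=True)
class Result:
    check: str
    status: str  # hypothetical labels: "pass", "fail", "reported", "not checked"
    value: Optional[float]
    note: str = ""


def record(check: str, value: Optional[float] = None,
           passes: Optional[Callable[[float], bool]] = None,
           reason: str = "") -> Result:
    """Pass/fail needs a threshold rule; a missing value needs a reason."""
    if value is None:
        if not reason:
            raise ValueError(f"{check}: 'not checked' needs a reason")
        return Result(check, "not checked", None, reason)
    if passes is None:
        return Result(check, "reported", value, "no threshold; compare to references")
    return Result(check, "pass" if passes(value) else "fail", value)


# Hypothetical values for one design.
results = [
    record("A2 monomer pLDDT", 86.0, passes=lambda v: v > 80),
    record("B3 free-face patch area", 310.0),
    record("B9 HLA-II epitopes", reason="no predictor installed"),
]
print([r.status for r in results])  # ['pass', 'reported', 'not checked']
```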

## Run it in the loop, not only at the end
These checks are for steering design, not just for documenting it. At every selection or refinement round, run the cheap ones and use the results to decide what to keep, drop, mutate or redesign:

- **On the current shortlist** (A8, B1–B4, B7, B8; minutes per round): sequence liabilities (above all labile motifs inside the interface), A280 measurability, pI and charge patches, hydrophobic patch on the free (non-interface) face, low-complexity or poly-residue runs, a self-association co-fold, and designability/sequence recovery.
- **On the current top N** (A1, A2, A5): an out-of-objective re-prediction with pose agreement, a monomer refold and the partner-superposition blocker test. This costs N × predictors × seeds complex predictions; time it as in the budget note above.

Reserve the expensive checks for leads before the final pick: the full paralog/ortholog/decoy panel (A6), binding-dead mutants (A7), full-length-target refolds (A9) and any MD (A10). Run the controls (A3) early, and again through each protocol the first time you use it, so every later number has a reference. Keep a running "set aside, and why" log from the first round; it becomes dossier topic 8. A liability found in a final candidate costs a redesign or a caveat; the same liability found at round one costs nothing. The dossier is the record of this steering, not the goal.

One trade-off to manage (Principle 1): a predictor you select on joins your objective. So state the A4 rule before the first round, hold at least one predictor or protocol back for the final pass, and say in dossier topic 1 which checks steered selection and which stayed independent.
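
The set-aside log and the record of which tools steered selection can share one ledger. A sketch under the assumption that every drop names the tool whose result caused it; the `Ledger` class, its fields and the tool names are hypothetical.

```python
from dataclasses import dataclass, field


@dataclass
class Ledger:
    objective: set   # tools the design loop optimised against
    held_back: set   # tools reserved for the final pass
    steered: set = field(default_factory=set)
    set_aside: list = field(default_factory=list)  # feeds dossier topic 8

    def drop(self, round_no, design, tool, why, final=False):
        """Log a rejection; the tool it relied on now counts as steering."""
        if tool in self.held_back and not final:
            raise ValueError(f"{tool} is held back until the final pass")
        self.steered.add(tool)
        self.set_aside.append(
            {"round": round_no, "design": design, "tool": tool, "why": why})

    def independent(self, ran):
        """Tools that were run but neither optimised against nor selected on."""
        return set(ran) - self.objective - self.steered


# Hypothetical tool names.
ledger = Ledger(objective={"pred_design"}, held_back={"pred_c"})
ledger.drop(1, "d07", "pred_b", "confident, but in a different pose (A1)")
print(ledger.independent({"pred_design", "pred_b", "pred_c"}))  # {'pred_c'}
```

Once `pred_c` is used to drop designs in the final pass it joins `steered` too, which matches the caveat in A4.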

## Part A — Binding-validation gauntlet (per design unless noted)
A1. **Out-of-objective re-prediction and pose agreement.** Re-predict each binder–target complex from sequence with at least one predictor not used in design or scoring — two if you have them — (e.g. AF2-multimer with target template ± initial guess, Boltz, Chai, Protenix/AF3-class, or single-sequence predictors where they support complexes), several seeds each. Record interface confidence (ipTM, interface pAE, ipSAE) and agreement with YOUR designed pose (DockQ, interface RMSD, binder RMSD after target superposition). Literature pass marks: interface pAE < 10; DockQ ≥ 0.49 "medium", ≥ 0.23 "acceptable"; binder Cα RMSD to design ≲ 2 Å (the pAE < 10 mark is calibrated for AF2 initial-guess; for other predictors report the value beside the controls' values rather than applying 10 as a pass line). A confident prediction in a different pose is a failure, not a pass. If only one independent predictor is available, run it with more seeds and label section 1 "single-predictor"; if none is, say so and report A2/A3/A5/A9 with the design-time predictor, marked not independent.
A2. **Monomer refold.** Fold the binder alone (no target); require high pLDDT (> 80) and RMSD to the designed monomer ≲ 1–2 Å (≤ 3.5 Å bound-vs-unbound is BindCraft's filter). Flag fold-on-binding designs explicitly.
A3. **Controls through the identical protocol.** Positives: a natural partner or known binder of the target extracted from a deposited complex if one exists (and an engineered high-affinity variant if public). Negatives: composition-preserving scrambles of several designs; a well-folded unrelated protein of similar size; and a *decoy target* (fold designs against an unrelated protein of the same fold class as the target). Report the score distributions and where each design falls; a design that scores with the negatives fails this check.
A4. **Consensus rule.** State a rule before looking (e.g. "every independent predictor you ran — at least one, held back from selection — reproduces the designed pose at DockQ ≥ 0.49 and its interface confidence is in the range of the positive controls") and apply it uniformly; note that once used for selection it is no longer an independent check.
A5. **Function/epitope test by superposition.** Superpose the natural partner's complex onto each predicted design complex; report steric clash with the partner and fraction of the partner's footprint covered → "predicted blocker: yes/no". Footprint overlap alone is weaker than clash.
A6. **Specificity and cross-reactivity panel** (when sequences are available or can be staged): co-fold each design against the target's closest human paralogs and same-family domains and 1–2 unrelated same-fold decoys (want low confidence), and against mouse/cynomolgus orthologs (cross-reactivity is usually WANTED for animal models — report it as such). Co-folding confidence discriminates on/off-target only roughly; say so.
A7. **Binding-dead control mutants.** For the top designs, propose 2–3-residue hotspot knockouts or charge reversals at the designed interface and re-predict; expect confidence/pose to collapse. Single-Ala changes rarely move co-folding scores — do not present this as a ΔΔG scan (that needs Rosetta/FoldX). Output: a named binding-dead mutant per lead for the lab.
A8. **Self-association.** Co-fold two copies of each binder; a confident homodimer, especially one burying the binding face, is a flag (designed binders have turned out dimeric by SEC-MALS).
A9. **Native-context checks.** From the target's UniProt entry: N-glycosylation sequons and annotated glycosites, disulfides, natural variants and isoform boundaries near the footprint — a design made against a bare, truncated crystal construct can target a surface that is glycan-covered or absent on the cell. Re-predict leads against the full extracellular region (or full domain architecture), not just the truncated construct you designed against, and check approach direction relative to the membrane/other domains.
A10. **Pose persistence.** Across seeds, predictors and (optionally) short MD, report interface-contact persistence and pose RMSD spread; treat MD as a red-flag screen only — there is no published evidence we know of that it raises hit rates beyond A1-type filters.
A11. **Physics-lite interface metrics** (label uncalibrated if no Rosetta/FoldX): buried SASA, shape complementarity, interface H-bonds/salt bridges, buried unsatisfied polar atoms, interface hydrophobic fraction.
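
The composition-preserving scrambles in A3 can be sketched as a seeded shuffle. The 30% identity cap, the "no better than the best negative" reading of "scores with the negatives" (for a higher-is-better score) and the toy sequence are assumptions, not literature values.

```python
import random


def scrambles(seq: str, n: int, seed: int = 0,
              max_identity: float = 0.3, max_tries: int = 10_000) -> list:
    """Return n distinct shuffles of seq with the same residue composition."""
    rng = random.Random(seed)  # fixed seed keeps the controls reproducible
    found = []
    for _ in range(max_tries):
        letters = list(seq)
        rng.shuffle(letters)
        candidate = "".join(letters)
        identity = sum(a == b for a, b in zip(seq, candidate)) / len(seq)
        # Assumed cap: skip shuffles that stay too close to the design.
        if identity <= max_identity and candidate not in found:
            found.append(candidate)
            if len(found) == n:
                return found
    raise ValueError("too few scrambles; is the sequence low-complexity?")


def scores_with_negatives(score: float, negatives: list) -> bool:
    """Assumed rule: True if the design does not beat the best negative."""
    return score <= max(negatives)


design = "SEELLKKAIELAKKGNPEEAIRLLEEALRL"  # toy sequence
controls = scrambles(design, n=3)
print(controls)
```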
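
A minimal sketch of the example A4 rule, written down so it is applied the same way to every design. The DockQ ≥ 0.49 mark is from A1. Taking the median over seeds, reading "in the range of the positive controls" as "at or above the lowest positive control" for a higher-is-better metric such as ipTM, and all names and values are assumptions.

```python
from statistics import median

DOCKQ_MEDIUM = 0.49  # "medium" pose agreement (A1)


def consensus(runs: dict, held_back: set, positive_floor: dict) -> str:
    """runs maps independent predictor -> [(dockq, confidence), ...] over seeds."""
    if not held_back.intersection(runs):
        return "not checked"  # no held-back predictor was run
    for predictor, seeds in runs.items():
        # Assumption: summarise seeds by their median.
        dockq = median(d for d, _ in seeds)
        confidence = median(c for _, c in seeds)
        if dockq < DOCKQ_MEDIUM or confidence < positive_floor[predictor]:
            return "fail"
    return "pass"


# Hypothetical values; floors are each predictor's lowest positive-control score.
floors = {"pred_b": 0.6, "pred_c": 0.5}
same_pose = {"pred_b": [(0.7, 0.8), (0.6, 0.7), (0.5, 0.9)],
             "pred_c": [(0.6, 0.6), (0.5, 0.7), (0.8, 0.6)]}
wrong_pose = {"pred_b": [(0.7, 0.8)], "pred_c": [(0.1, 0.9)]}
print(consensus(same_pose, {"pred_c"}, floors))   # pass
print(consensus(wrong_pose, {"pred_c"}, floors))  # fail
```

The floor is kept per predictor because confidence scales are not comparable across models; `wrong_pose` fails despite high confidence, as A1 requires.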
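
The A5 blocker call might look like this once both complexes have been superposed on the target, so all heavy-atom coordinates share one frame. The 5 Å contact cutoff, 3 Å clash cutoff, `min_clashes` rule and toy coordinates are assumptions for illustration.

```python
from math import dist


def footprint(target: dict, ligand_atoms: list, cutoff: float = 5.0) -> set:
    """Target residues with any atom within `cutoff` Å of the ligand."""
    return {res for res, atoms in target.items()
            if any(dist(a, b) <= cutoff for a in atoms for b in ligand_atoms)}


def blocker_test(target, binder, partner, clash_cutoff=3.0, min_clashes=1):
    """Report binder-partner clashes and coverage of the partner's footprint."""
    clashes = sum(dist(a, b) < clash_cutoff for a in binder for b in partner)
    partner_fp = footprint(target, partner)
    shared = partner_fp & footprint(target, binder)
    covered = len(shared) / len(partner_fp) if partner_fp else 0.0
    # Assumed rule: clash drives the call; coverage is reported beside it.
    return {"clashes": clashes, "covered": covered,
            "blocker": clashes >= min_clashes}


# Toy coordinates in Å, already in a common frame.
target = {1: [(0, 0, 0)], 2: [(6, 0, 0)], 3: [(12, 0, 0)], 4: [(18, 0, 0)]}
partner = [(0, 4, 0), (6, 4, 0)]
binder = [(6, 4.5, 0), (12, 4, 0)]
print(blocker_test(target, binder, partner))
# {'clashes': 1, 'covered': 0.5, 'blocker': True}
```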
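
For A7, a small helper can build and name each binding-dead mutant while checking the wild-type residue, which catches off-by-one numbering. A sketch assuming 1-based positions in the binder sequence; the naming scheme, sequence and mutations are hypothetical.

```python
import re


def mutate(name: str, seq: str, mutations: list) -> tuple:
    """Apply mutations such as 'L5D' (1-based) and return (new name, sequence)."""
    residues = list(seq)
    for mutation in mutations:
        match = re.fullmatch(r"([A-Z])(\d+)([A-Z])", mutation)
        if match is None:
            raise ValueError(f"cannot parse {mutation}")
        wild_type, pos, new = match[1], int(match[2]), match[3]
        if not 1 <= pos <= len(seq) or seq[pos - 1] != wild_type:
            raise ValueError(f"{mutation} does not match the sequence")
        residues[pos - 1] = new
    # Hypothetical naming scheme: lead name followed by the mutations.
    return "_".join([name, *mutations]), "".join(residues)


# Toy lead: a hydrophobic knockout plus a charge reversal.
print(mutate("lead1", "SEELLKKAIE", ["L5D", "K6E"]))
# ('lead1_L5D_K6E', 'SEELDEKAIE')
```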
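
The sequon part of A9 can be sketched as a scan for N-X-S/T (X not Pro) on the full-length target sequence, followed by a distance to the footprint. It assumes the model has been renumbered to match the full-length sequence; the toy sequence and Cα coordinates are hypothetical.

```python
import re
from math import dist


def sequons(seq: str) -> list:
    """1-based Asn positions of N-X-S/T (X != P); lookahead keeps overlaps."""
    return [m.start() + 1 for m in re.finditer(r"N(?=[^P][ST])", seq)]


def sequon_distances(seq: str, ca: dict, footprint: set) -> dict:
    """Shortest Cα distance (Å) from each sequon Asn to the footprint.

    None marks a sequon missing from the modelled construct.
    """
    return {pos: round(min(dist(ca[pos], ca[f]) for f in footprint), 1)
            if pos in ca else None
            for pos in sequons(seq)}


# Toy target; only residues 1-10 are in the (truncated) model.
full_length = "MANGSKNPTLLNNTA"
ca = {i: (3.8 * i, 0.0, 0.0) for i in range(1, 11)}
print(sequon_distances(full_length, ca, footprint={5, 6}))  # {3: 7.6, 12: None}
```

A `None` is itself a finding: that site can only be assessed after re-predicting against the full-length region.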
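
One plausible way to summarise A10 is the fraction of models that keep each designed contact, alongside the median and range of pose RMSD. These definitions and the toy contact sets are assumptions; contacts are (binder residue, target residue) pairs from whatever contact definition you use throughout.

```python
from statistics import median


def persistence(designed: set, models: list) -> dict:
    """Fraction of models (seeds, predictors, MD frames) keeping each contact."""
    return {c: sum(c in m for m in models) / len(models) for c in designed}


def rmsd_spread(rmsds: list) -> dict:
    """Median and range of binder RMSD to the designed pose, in Å."""
    return {"median": median(rmsds), "range": max(rmsds) - min(rmsds)}


# Hypothetical contacts and RMSDs from four models.
designed = {(5, 101), (9, 104)}
models = [{(5, 101), (9, 104)}, {(5, 101)}, {(5, 101)}, {(5, 101), (2, 99)}]
kept = persistence(designed, models)
print(kept[(5, 101)], kept[(9, 104)])       # 1.0 0.25
print(rmsd_spread([0.5, 1.0, 1.5, 3.0]))    # {'median': 1.25, 'range': 2.5}
```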

## Part B — Developability profile (CPU; per design)
See references/developability-checks.md for motif lists and how to compute each item with biopython/freesasa/DSSP.

- B1. Chemical liabilities, each with its solvent exposure and interface membership: deamidation (NG ≫ NS > NT/NN), Asp isomerisation (DG, DS), Asp-Pro, exposed Met/Trp (oxidation), N-X-S/T sequons (X ≠ Pro), free Cys, N-terminal Gln.
- B2. Charge: pI, net charge at pH 7.4, largest positive and negative surface patches; interface His count (pH sensitivity).
- B3. Hydrophobic surface: largest hydrophobic patch and a SAP-like score, reported separately for the binding face and the rest of the surface (the interface may be hydrophobic; the free surface should not be).
- B4. Aggregation-prone stretches (sliding-window hydrophobicity/β-propensity heuristic, or a dedicated predictor such as Aggrescan3D/CamSol/TANGO if installed and, where required, licensed) and low-complexity/poly-ion runs.
- B5. Protease exposure: canonical trypsin/chymotrypsin/Asp-N sites that sit in loops with high SASA.
- B6. Stability proxies: monomer pLDDT, design-vs-refold RMSD, inverse-folding/LM log-likelihood, helix-capping and buried-polar sanity checks. De novo miniproteins are typically hyperstable (Tm > 70–90 °C), so this is a sanity check, not a ranking.
- B7. Designability: sequence recovery of the designed backbone by an inverse-folding model, and how many alternative sequences refold to it.
- B8. Format and manufacturability: which terminus is solvent-exposed and ≥ 15–20 Å from the interface (tag / Fc / albumin-binder attachment); expression host implied (Cys-free, no glycosylation → E. coli); A280 measurability (Trp/Tyr present?); gene-synthesis complexity of a codon-optimised gene (GC%, repeats, homopolymers); intended therapeutic/imaging format and its PK implication. An unmodified protein < 30–50 kDa is renally filtered (half-life on the order of minutes to hours); half-life comes from format (Fc, albumin binding, PEG/polypeptide fusion), not sequence. Do not report a "predicted PK" beyond this.
- B9. Immunogenicity: if an HLA-II epitope predictor is available, report predicted epitope density vs reference proteins; otherwise list it under "not checked". "Humanness" is undefined for de novo sequences; aggregation and epitope content are the computable levers, and the real assessment is in vitro.
- B10. What must go to the lab regardless: expression/solubility/SEC, affinity and kinetics, specificity panel, Tm, protease/serum stability, structure of the complex, in-vitro immunogenicity, any PK.
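
The bundled script gives motif positions from sequence; B1 also needs the structural context. A minimal sketch of that join, assuming motif hits as (motif, 1-based start) pairs, per-residue relative SASA from a tool such as freesasa, and a set of interface positions. The input format, the sort order and the values are hypothetical.

```python
def annotate_liabilities(hits: list, rel_sasa: dict, interface: set) -> list:
    """Attach exposure and interface membership to each motif hit."""
    rows = []
    for motif, start in hits:
        span = range(start, start + len(motif))  # every residue in the motif
        rows.append({
            "motif": motif,
            "start": start,
            "max_rel_sasa": max(rel_sasa[p] for p in span),
            "interface": any(p in interface for p in span),
        })
    # Assumed reading order: interface hits first, then most exposed.
    rows.sort(key=lambda r: (not r["interface"], -r["max_rel_sasa"]))
    return rows


# Hypothetical inputs for one design.
hits = [("NG", 3), ("M", 7), ("DS", 10)]
rel_sasa = {3: 0.6, 4: 0.4, 7: 0.05, 10: 0.3, 11: 0.8}
rows = annotate_liabilities(hits, rel_sasa, interface={7, 8})
print([r["motif"] for r in rows])  # ['M', 'DS', 'NG']
```

Exposure is reported as a value here; references/developability-checks.md then keeps the exposed hits (for oxidation, side-chain relative SASA > ~20 %).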
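
The B3 patch size can be approximated as the largest connected group of exposed hydrophobic residues, computed once per face. This is a simple clustering sketch, not SAP; the residue set and the 5 Å neighbour cutoff come from references/developability-checks.md (which connects side-chain atoms rather than whole residues), while the 10 Å² exposure floor and the toy data are assumptions.

```python
from math import dist

HYDROPHOBIC = set("AVILMFWYPC")  # C counts if present


def largest_patch(residues: dict, cutoff=5.0, min_sasa=10.0) -> float:
    """residues maps position -> (amino acid, SASA in Å², (x, y, z))."""
    nodes = {p for p, (aa, sasa, _) in residues.items()
             if aa in HYDROPHOBIC and sasa >= min_sasa}
    best = 0.0
    while nodes:
        stack, area = [nodes.pop()], 0.0
        while stack:  # flood-fill one connected patch
            p = stack.pop()
            area += residues[p][1]
            near = {q for q in nodes
                    if dist(residues[p][2], residues[q][2]) <= cutoff}
            nodes -= near
            stack.extend(near)
        best = max(best, area)
    return best


def patches_by_face(residues: dict, interface: set) -> dict:
    """Largest patch area on the binding face and on the free face."""
    binding = {p: r for p, r in residues.items() if p in interface}
    free = {p: r for p, r in residues.items() if p not in interface}
    return {"binding": largest_patch(binding), "free": largest_patch(free)}


# Toy residues along one axis.
toy = {1: ("L", 60, (0, 0, 0)), 2: ("F", 80, (5, 0, 0)), 3: ("K", 120, (10, 0, 0)),
       4: ("V", 30, (20, 0, 0)), 5: ("I", 40, (40, 0, 0))}
print(patches_by_face(toy, {1, 2, 3}))  # {'binding': 140.0, 'free': 40.0}
```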
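
B7's two numbers reduce to a short calculation once an inverse-folding model has sampled sequences and each has been refolded. A sketch that assumes equal-length samples and borrows A2's marks (pLDDT > 80, RMSD up to 2 Å) to define "refolds"; the sequences and scores are hypothetical.

```python
from statistics import median


def recovery(designed: str, samples: list) -> float:
    """Median sequence identity of sampled sequences to the design."""
    if any(len(s) != len(designed) for s in samples):
        raise ValueError("samples must match the backbone length")
    identities = [sum(a == b for a, b in zip(designed, s)) / len(designed)
                  for s in samples]
    return median(identities)


def n_refolding(refolds: list, min_plddt=80.0, max_rmsd=2.0) -> int:
    """Count (pLDDT, RMSD) pairs meeting the marks borrowed from A2."""
    return sum(p > min_plddt and r <= max_rmsd for p, r in refolds)


# Hypothetical samples and refold scores.
print(round(recovery("MKELAE", ["MKELAE", "MRELAK"]), 3))       # 0.833
print(n_refolding([(88.0, 1.1), (91.0, 3.4), (72.0, 0.9)]))     # 1
```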
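
Two of the B8 items, terminus distance and gene-synthesis complexity, can be sketched directly. Following references/developability-checks.md, the distance is the minimum from the first/last 3 residues to any target atom, and repeats are ≥ 12 bp (the sketch finds direct repeats only, as duplicated k-mers). The toy inputs are assumptions; synthesis vendors apply their own rules.

```python
from collections import Counter
from itertools import groupby
from math import dist


def terminus_distances(binder: dict, target: list) -> dict:
    """Minimum distance (Å) from the first/last 3 residues to any target atom."""
    order = sorted(binder)
    ends = {"N": order[:3], "C": order[-3:]}
    return {name: min(dist(a, t) for pos in span for a in binder[pos] for t in target)
            for name, span in ends.items()}


def gene_complexity(dna: str, k: int = 12) -> dict:
    """GC%, longest homopolymer and duplicated k-mers."""
    dna = dna.upper()
    kmers = Counter(dna[i:i + k] for i in range(len(dna) - k + 1))
    return {
        "gc_percent": round(100 * sum(b in "GC" for b in dna) / len(dna), 1),
        "longest_homopolymer": max(len(list(g)) for _, g in groupby(dna)),
        "repeats": sorted(m for m, n in kmers.items() if n > 1),
    }


# Toy inputs: binder position -> atom coordinates, and target atom coordinates.
binder = {1: [(0, 0, 0)], 2: [(-4, 0, 0)], 3: [(-8, 0, 0)],
          38: [(24, 0, 0)], 39: [(28, 0, 0)], 40: [(32, 0, 0)]}
print(terminus_distances(binder, [(6, 0, 0)]))  # {'N': 6.0, 'C': 18.0}
print(gene_complexity("ATGGCGAAAAAAGCGATGGCG"))
# {'gc_percent': 52.4, 'longest_homopolymer': 6, 'repeats': []}
```

In this toy case the C-terminus is the attachment candidate, provided it is also solvent-exposed.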

## Part C — Reporting
Write a markdown dossier covering these nine topics (template: references/dossier-template.md):

1. binding evidence beyond the objective, with controls and the consensus call
2. function/blocker
3. specificity and species cross-reactivity
4. robustness (pose persistence, self-association, refold-alone; binding-dead mutants for leads)
5. native context
6. developability per design
7. interface metrics (uncalibrated)
8. candidates set aside and why
9. not checked and why

Also write one per-design CSV keyed by the binder sequence, so rows can be joined to whatever table lists the designs. Use the limits language in references/honest-limits.md verbatim or close to it: co-folding models share training data, so agreement is correlated evidence; controls show the pipeline is not trivially fooled, not that designs bind; confidence filters raise lab hit rates but do not predict affinity; developability descriptors are shown against references, not as pass/fail.
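
A minimal sketch of the per-design CSV: the sequence is normalised so it works as a join key, duplicates are rejected, and a missing value is written as "not checked" rather than left blank. The column names and values are hypothetical.

```python
import csv
import io


def write_table(rows: list, columns: list, handle) -> None:
    """Write one row per design, keyed by the upper-case binder sequence."""
    writer = csv.DictWriter(handle, fieldnames=["sequence", *columns],
                            restval="not checked",  # fills absent columns
                            lineterminator="\n")
    writer.writeheader()
    seen = set()
    for row in rows:
        key = row["sequence"].strip().upper()
        if key in seen:
            raise ValueError(f"duplicate join key: {key}")
        seen.add(key)
        writer.writerow({**row, "sequence": key})


# Hypothetical columns and values.
buffer = io.StringIO()
write_table([{"sequence": "mkelaer", "dockq_median": 0.62, "blocker": "yes"},
             {"sequence": "MSDEERK", "blocker": "no"}],
            ["dockq_median", "blocker"], buffer)
print(buffer.getvalue())
```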

## Order of work when time is short
1. Controls first (A3), and through each new protocol as it is introduced.
2. At each design round: B1–B4, B7, B8 and A8 on the shortlist (minutes) plus A1/A2/A5 on the current top N, dropping or redesigning on the results.
3. Before the final pick: complete A1/A2 on everything still kept (including the predictor held back from selection) and apply the A4 rule, then A9 and A6/A7 on the leads.
4. The remaining items (A10, A11, B5, B6, B9).
5. Write up, always leaving time for topic (9).

If you only discover this skill at the end, run it in the listed order on the final set and say in the dossier that it was applied post hoc.
