# Back-tests — what the screen sees, and a public reference panel for developability

> Everything on this page is computed: structure-predictor confidence, and descriptors calculated from sequences and structures, for public reference proteins only. Nothing here is a binding, expression, stability or safety measurement, no reference protein was assayed for this page, and no design from any session appears on it: results from real runs live in `example-run/` and `evals/`, never here.

Two questions arrive with every panel. Does the screen that scored it recognise proteins known to bind this target, and reject proteins that do not? And on the properties a developability group computes first, do the designs resemble proteins that have been given to patients? The rubric's Part 3 answers the first with four controls; section 1 widens it to marketed antibodies, published de novo binders and format-matched decoys, all public sequences. The second has no answer key for miniproteins, so section 2 gives a public reference panel of marketed, clinical-stage and research small proteins with their computed descriptor ranges, for your dossier to be read against. Both were computed on the public PD-L1 sample target with open tools and no design session in the loop. Read them as a description of the instrument and a yardstick, not as evidence about any panel.

## 1. Known binders and non-binders through the same screen

### Method

Twenty-six public sequences went through the screen exactly as `rubric.md` Part 3 describes it: ESMFold2 in its fast single-sequence configuration, ESMFold2 in its full configuration with the target's alignment, and Protenix with the target's alignment, all against the same 115-residue PD-L1 construct (UniProt Q9NZQ7, residues 18–132). Each program ran five seeds and the best seed was kept. Interface confidence is ipSAE (Dunbrack, 2025), taken as the lower of the two chain directions; "all three" is the mean of the three programs' values. The three programs were run in accelerated open builds of the kind the guide's section 4 links; other builds of the same programs may give values that differ in the second decimal. The binder side is always folded from its sequence alone, and no similarity filter was applied. Every sequence comes from, or is built from, a public entry:

- **The Part 3 anchors**, measured again in the same batch: natural PD-1 (PDB 4ZQK, chain B), the engineered high-affinity PD-1 (PDB 5IUS, chain A), shuffled natural PD-1, barstar (PDB 1BRS, chain D), and barstar with its own partner barnase.
- **Known PD-L1 binders in other formats**: the single-domain antibody KN035 (PDB 5JDS, chain B, tags removed), which is the PD-L1-binding domain of envafolimab; the variable regions (Fv) of atezolizumab, durvalumab, avelumab and BMS-936559, taken from their PD-L1 co-crystal entries (PDB 5X8L, 5X8M, 5GRJ, 5GGT) and checked against the INN sequence where ChEMBL holds one (CHEMBL3707227, CHEMBL3301587); and the published de novo PD-L1 binders DBL1_03 (PDB 7XYQ, chain B) and DBL2_02 (PDB 7XAD, chain C) of Gainza et al., *Nature* 2023.
- **Presumed non-binders** matched to those formats. Binders of unrelated targets: one single domain of caplacizumab (PDB 7EOW, chain B), the single-chain Fv brolucizumab (INN, CHEMBL3707357), an anti-EGFR adnectin (PDB 3QWQ, chain B), the anti-HER2 DARPin H10-2-G (PDB 4HRN, chain A), the anti-HER2 affibody ZHER2:342 (PDB 3MZW, chain B), an anti-CTLA-4 anticalin (PDB 3BX7, chain A) and the de novo interleukin-2 mimetic Neoleukin-2/15 (PDB 6DG6). Folded proteins with no binding role: Top7 (PDB 1QYS), α3D (PDB 2A3D), protein G B1 domain (PDB 1PGA), ubiquitin (PDB 1UBQ). None has, to our knowledge, been assayed against PD-L1; "non-binder" is a presumption.
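
The scoring rule (lower ipSAE direction, best of five seeds, mean of three programs) can be sketched as follows. This is a minimal reading of ipSAE, not the screen's code. The 10 Å PAE cutoff, the 1 Å floor on the distance scale, the function names and the toy matrix are all assumptions, and Dunbrack's script may treat short interfaces slightly differently.

```python
from statistics import mean

PAE_CUTOFF = 10.0  # Å; assumed, the page does not state the cutoff used


def d0(n):
    """TM-score-style distance scale for n residues (1.0 Å floor is assumed)."""
    if n <= 15:
        return 1.0
    return max(1.0, 1.24 * (n - 15) ** (1 / 3) - 1.8)


def ipsae_directional(pae, rows, cols, cutoff=PAE_CUTOFF):
    """Best per-residue score, aligning on `rows` and scoring `cols`."""
    best = 0.0
    for i in rows:
        # Only partner residues predicted with PAE under the cutoff count.
        kept = [pae[i][j] for j in cols if pae[i][j] < cutoff]
        if kept:
            scale = d0(len(kept))
            best = max(best, mean(1 / (1 + (p / scale) ** 2) for p in kept))
    return best


def ipsae_min(pae, chain_a, chain_b):
    """The lower of the two chain directions."""
    return min(ipsae_directional(pae, chain_a, chain_b),
               ipsae_directional(pae, chain_b, chain_a))


def all_three(seed_scores):
    """Map {program: [score per seed]} to (best per program, mean of bests)."""
    best = {program: max(scores) for program, scores in seed_scores.items()}
    return best, mean(best.values())


# Hypothetical four-residue PAE matrix: residues 0-1 are chain A, 2-3 chain B.
TOY_PAE = [[0, 0, 1, 1],
           [0, 0, 30, 30],
           [2, 30, 0, 0],
           [2, 30, 0, 0]]
print(round(ipsae_min(TOY_PAE, [0, 1], [2, 3]), 2))  # 0.2 (directions: 0.5, 0.2)
```

Taking the lower direction is the conservative choice: a complex scores well only if each chain is confidently placed relative to the other.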

The screen takes one chain per binder, so each Fv was made single-chain twice: heavy variable domain, a (Gly₄Ser)₃ linker, light variable domain; and the reverse. These constructs are the guide's, made for this page. None is a marketed format, no linker is resolved in any of the deposited structures, and the two orientations of one antibody are not independent observations. Tags were removed where the entry marks them; DBL1_03 keeps a five-residue N-terminal remnant, per the depositors' numbering.
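
A minimal sketch of that construction. The function name, the record fields and the eight-residue domains are hypothetical placeholders; real heavy and light variable domains would come from the PDB or INN entry.

```python
LINKER = "GGGGS" * 3  # (Gly4Ser)3, 15 residues


def single_chain_pair(antibody, vh, vl):
    """Return both orientations, each tagged with its parent antibody."""
    return [
        {"antibody": antibody, "orientation": "heavy-linker-light",
         "sequence": vh + LINKER + vl},
        {"antibody": antibody, "orientation": "light-linker-heavy",
         "sequence": vl + LINKER + vh},
    ]


# Placeholder fragments, not real variable domains.
constructs = single_chain_pair("example Fv", "EVQLVESG", "DIQMTQSP")
independent = len({c["antibody"] for c in constructs})
print(len(constructs), independent)  # 2 1
```

Carrying the parent name on each record makes it easy to count an antibody once, however many orientations were screened.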

### Results

| Role | Protein (public source) | Residues | ESMFold2, fast | ESMFold2, full + alignment | Protenix + alignment | All three |
|---|---|---|---|---|---|---|
| anchor: binder | Natural PD-1 ectodomain (PDB 4ZQK, chain B) | 118 | 0.81 | 0.82 | 0.85 \* | 0.83 |
| anchor: binder | Engineered high-affinity PD-1 (PDB 5IUS, chain A) | 129 | 0.82 | 0.82 | 0.87 | 0.84 |
| anchor: negative | Shuffled natural PD-1 | 118 | 0.00 | 0.00 | 0.00 | 0.00 |
| anchor: negative | Barstar (PDB 1BRS, chain D), against PD-L1 | 89 | 0.00 | 0.01 | 0.07 | 0.03 |
| known binder | KN035 single-domain antibody (PDB 5JDS, chain B) | 128 | 0.02 | 0.28 | 0.01 | 0.10 |
| known binder | Atezolizumab Fv, heavy–linker–light (PDB 5X8L; INN) | 240 | 0.10 | 0.02 | 0.02 | 0.05 |
| known binder | Atezolizumab Fv, light–linker–heavy | 240 | 0.16 | 0.01 | 0.02 | 0.07 |
| known binder | Durvalumab Fv, heavy–linker–light (PDB 5X8M; INN) | 244 | 0.01 | 0.00 | 0.22 | 0.08 |
| known binder | Durvalumab Fv, light–linker–heavy | 244 | 0.01 | 0.00 | 0.01 | 0.01 |
| known binder | Avelumab Fv, heavy–linker–light (PDB 5GRJ) | 245 | 0.81 | 0.78 | 0.88 \* | 0.83 |
| known binder | Avelumab Fv, light–linker–heavy | 245 | 0.79 | 0.79 | 0.88 \* | 0.82 |
| known binder | BMS-936559 Fv, heavy–linker–light (PDB 5GGT) | 244 | 0.78 | 0.68 | 0.46 | 0.64 |
| known binder | BMS-936559 Fv, light–linker–heavy | 244 | 0.78 | 0.68 | 0.58 \* | 0.68 |
| known binder | DBL1_03, de novo (PDB 7XYQ, chain B) | 124 | 0.02 | 0.66 | 0.33 | 0.34 |
| known binder | DBL2_02, de novo (PDB 7XAD, chain C) | 105 | 0.81 | 0.78 | 0.84 | 0.81 |
| presumed non-binder | Top7, de novo fold (PDB 1QYS) | 100 | 0.17 | 0.11 | 0.44 | 0.24 |
| presumed non-binder | α3D, de novo three-helix bundle (PDB 2A3D) | 73 | 0.03 | 0.00 | 0.01 | 0.01 |
| presumed non-binder | Protein G, B1 domain (PDB 1PGA) | 56 | 0.00 | 0.15 | 0.02 | 0.05 |
| presumed non-binder | Ubiquitin (PDB 1UBQ) | 76 | 0.01 | 0.01 | 0.13 | 0.05 |
| presumed non-binder | Neoleukin-2/15, de novo interleukin-2 mimetic (PDB 6DG6, chain A) | 100 | 0.00 | 0.01 | 0.02 | 0.01 |
| presumed non-binder | Caplacizumab, one single domain (PDB 7EOW, chain B) | 128 | 0.00 | 0.00 | 0.03 | 0.01 |
| presumed non-binder | Brolucizumab, single-chain Fv (INN, CHEMBL3707357) | 252 | 0.01 | 0.01 | 0.42 | 0.15 |
| presumed non-binder | Anti-EGFR adnectin (PDB 3QWQ, chain B) | 108 | 0.22 | 0.12 | 0.33 | 0.22 |
| presumed non-binder | Anti-HER2 DARPin H10-2-G (PDB 4HRN, chain A) | 124 | 0.01 | 0.22 | 0.25 | 0.16 |
| presumed non-binder | Anti-HER2 affibody ZHER2:342 (PDB 3MZW, chain B) | 58 | 0.02 | 0.05 | 0.13 | 0.06 |
| presumed non-binder | Anti-CTLA-4 anticalin (PDB 3BX7, chain A) | 178 | 0.00 | 0.00 | 0.01 | 0.00 |
| scale | Barstar with its own partner barnase (PDB 1BRS), a different target | 89 + 110 | 0.89 | 0.89 † | not run | — |

\* Protenix's best-of-five value rests on one or two seeds; the other seeds gave near-zero interface confidence (natural PD-1: one seed at 0.85, four at 0.01; avelumab: two seeds in one orientation and one seed in the other; BMS-936559 light–linker–heavy: one seed). Both ESMFold2 configurations placed every binder they recognised on all five seeds.

† Single-sequence mode: the screen has no alignment for barnase, and Protenix was not run on this pair for the same reason.

The anchors reproduce the Part 3 table, measured the day before, to within 0.02 in every entry, so the two batches are on one ruler.
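
One way to produce the asterisk mechanically is to report seed support next to the best value. In this sketch the 0.5 line for "placed" and the function name are assumptions; the seed values are those quoted for natural PD-1 on Protenix.

```python
from statistics import median

PLACED = 0.5  # assumed ipSAE level at which a seed counts as placing the binder


def summarise_seeds(scores, placed=PLACED):
    """Best-of-n value plus how many seeds support it."""
    n_placed = sum(score >= placed for score in scores)
    return {
        "best": max(scores),
        "median": median(scores),
        "seeds_placed": n_placed,
        "marginal": 1 <= n_placed <= 2,  # the table's asterisk
    }


natural_pd1_protenix = summarise_seeds([0.85, 0.01, 0.01, 0.01, 0.01])
print(natural_pd1_protenix)
# {'best': 0.85, 'median': 0.01, 'seeds_placed': 1, 'marginal': True}
```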

### Reading

1. **Non-binders stay low.** The screen kept all thirteen negatives (the eleven presumed non-binders and the two negative anchors) below 0.25 on "all three" (highest: Top7 0.24, the adnectin 0.22, the DARPin 0.16, brolucizumab 0.15), and none reaches 0.5 on any seed of any program. The two antibody-format negatives (0.01, 0.15) score like the rest, so antibody format alone does not produce false positives. Protenix on its own is the noisiest on negatives (best seeds 0.44, 0.42, 0.33): the clean separation belongs to the three-program mean, not to any single program.
2. **Known binders split by format.** Counting each antibody once gives nine binders, and five are clearly recognised: the two binder anchors themselves, natural and engineered PD-1 (0.83, 0.84), then avelumab's Fv (0.83, 0.82), DBL2_02 (0.81) and BMS-936559's Fv (0.64, 0.68). One is marginal: DBL1_03 at 0.34, placed by the full ESMFold2 configuration on all five seeds (0.57–0.66) and by neither of the other programs. Three score like non-binders: KN035 (0.10), atezolizumab's Fv (0.05, 0.07) and durvalumab's Fv (0.08, 0.01). Six of nine therefore sit above every negative, DBL1_03 by only 0.10; the misses are the Fvs of two marketed anti-PD-L1 antibodies and the binding domain of a third, envafolimab, approved in China.
3. **The misses look like docking misses, not folding misses.** The missed single-chain Fvs are predicted with about the same chain confidence as the recognised ones (binder pLDDT 0.86–0.89 against 0.89–0.91 in the fast configuration, a chain average dominated by framework β-sheet and silent about the loops); KN035 is lower (0.77–0.79; 0.50–0.64 on Protenix). They are simply not placed on PD-L1: best-seed ipTM is 0.19–0.69 across programs, and ipSAE never exceeds 0.28. This is a blind spot of the screen for antibody-loop interfaces, not news about the antibodies. It is patchy rather than uniform: avelumab and BMS-936559, built the same way from entries of the same period, are found. Nothing at sequence level here explains which Fvs are found.
4. **Best-of-five hides how marginal some hits are.** Natural PD-1's Protenix value rests on one seed of five and avelumab's on one or two; no Protenix seed places BMS-936559's heavy–linker–light construct (best 0.46). DBL2_02 and the engineered PD-1 are placed on all five seeds by all three programs.
5. **Confidence, not affinity.** Where a binder is recognised the value runs 0.64–0.84 and does not track binding strength: the engineered PD-1, reported to bind thousands of times tighter than natural PD-1, scores 0.84 against 0.83; avelumab, the one recognised marketed antibody, scores 0.82–0.83; BMS-936559, which did not go beyond early-phase trials, scores 0.64–0.68. Expect a panel of designed helical miniproteins to score *above* every real binder in this table, and do not read that as tighter binding. These programs are most confident about idealised de novo proteins folded from one sequence and least sure of natural domains and antibody loops, and a panel selected with these same programs scores well on them by construction.
6. **So use it as a floor-and-ceiling check.** A design that scores with the negatives has failed. A design that scores with the binder anchors has earned a look by a protein scientist, nothing more. Do not use the score to rank designs against one another by "strength", and never against antibodies: the screen missed three of the five antibody-derived binders tested here, which are three of the four marketed ones.
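
The floor-and-ceiling reading can be sketched from the "all three" column alone. The scores are the table's. Taking the highest negative as the floor, the lowest recognised binder (0.64) as the upper edge, and an antibody's better orientation as its score are assumptions made for illustration, not calibrated thresholds.

```python
from collections import Counter

# "All three" for the two negative anchors and eleven presumed non-binders.
NEGATIVES = [0.00, 0.03, 0.24, 0.01, 0.05, 0.05, 0.01,
             0.01, 0.15, 0.22, 0.16, 0.06, 0.00]

# One entry per binder; Fvs list both orientations.
BINDERS = {
    "natural PD-1": [0.83], "engineered PD-1": [0.84], "KN035": [0.10],
    "atezolizumab Fv": [0.05, 0.07], "durvalumab Fv": [0.08, 0.01],
    "avelumab Fv": [0.83, 0.82], "BMS-936559 Fv": [0.64, 0.68],
    "DBL1_03": [0.34], "DBL2_02": [0.81],
}

FLOOR = max(NEGATIVES)  # assumed floor: the highest negative
UPPER_EDGE = 0.64       # assumed edge: the lowest recognised binder


def band(score):
    """Place a score in a band; bands carry no ranking within them."""
    if score <= FLOOR:
        return "with negatives"
    return "with binders" if score >= UPPER_EDGE else "marginal"


tally = Counter(band(max(scores)) for scores in BINDERS.values())
print(tally["with binders"], tally["marginal"], tally["with negatives"])  # 5 1 3
```

Returning a band rather than a number keeps the output from being sorted as if it were affinity.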

### Caveats that travel with these numbers

- Small numbers: nine binders in four formats, thirteen negatives, no error bars; the two orientations of each Fv are one observation.
- The single-chain Fv constructs are the guide's, not a marketed format; KN035 is the camelid-framework domain in PDB 5JDS, and the domain in marketed envafolimab may differ.
- Every binder here has a public PD-L1 co-crystal structure, and structure predictors are trained on that public database, so some may be partly recalled. Recall did not rescue atezolizumab, durvalumab or KN035; it may flatter the binders that were found.
- "Recognised" means a confident interface was output. We did not compare the predicted avelumab, BMS-936559 or DBL2_02 complexes with PDB 5GRJ, 5GGT or 7XAD; a DockQ calculation would say whether the confident poses are the right ones.
- Folding the binder without an alignment favours idealised de novo proteins over natural domains and antibodies, both here and in every panel scored this way.
- The negatives are presumed, not assayed.
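
The DockQ check named in these caveats combines three comparisons of a predicted complex with the deposited one: the fraction of native contacts recovered, the interface RMSD and the ligand RMSD. This sketch shows only the final combination, with the published scale constants and quality bands. The function names and input values are hypothetical, and the three inputs would come from a superposition tool.

```python
def dockq(fnat, irms, lrms):
    """Combine native-contact fraction, interface RMSD (Å) and ligand RMSD (Å)."""
    def scaled(rms, d):
        return 1 / (1 + (rms / d) ** 2)
    return (fnat + scaled(irms, 1.5) + scaled(lrms, 8.5)) / 3


def quality(score):
    """Conventional DockQ quality bands."""
    if score >= 0.80:
        return "high"
    if score >= 0.49:
        return "medium"
    if score >= 0.23:
        return "acceptable"
    return "incorrect"


# Invented inputs, not a result for any complex on this page.
score = dockq(fnat=0.5, irms=1.5, lrms=8.5)
print(score, quality(score))  # 0.5 medium
```

A pose with high ipSAE and an "incorrect" DockQ would be confidently wrong, which is the case the results table cannot rule out.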

## 2. Developability descriptors: a public reference panel

### Why a panel, not a threshold

There is no validated computational developability rule set for de novo miniproteins. Antibody rule sets (the Therapeutic Antibody Profiler, clinical-stage assay panels) are calibrated on IgGs and do not transfer to 6–13 kDa helical bundles. What a reviewer can do is compute the descriptors a developability group looks at first, for the designs *and* for small proteins that have been given to patients, and read one against the other. This section supplies the second half: a public reference panel and its computed ranges. The `binder-gauntlet` skill's Part B computes the same descriptors for your designs and reports them beside these (its Principle 4); nothing here is a pass line.

### The reference proteins

The panel holds twenty-four proteins with public sequences: sixteen marketed or clinical-stage, and eight research proteins (published de novo binders and folds, and engineered scaffolds standing in for clinical scaffold drugs of the same classes whose sequences are not public). "Status" is public record from labels and company statements, given so the table can be read; it was not re-verified for this page. The sequences of failed candidates are rarely published, and the failures and safety cases that could be included went wrong for reasons no sequence descriptor measures (pre-existing antibodies to a single-chain Fv framework and an intravitreal route; efficacy; portfolio decisions).

| Reference protein | Status | Sequence | Structure used (partner) |
|---|---|---|---|
| *Marketed or clinical (16)* | | | |
| Anakinra (IL-1 receptor antagonist) | marketed | INN (CHEMBL1201570) | PDB 1IRA (IL-1 receptor type 1) |
| Aprotinin | marketed; suspended for some years after a safety trial | PDB 4PTI = INN (CHEMBL1201619) | PDB 4PTI (none) |
| Desirudin (hirudin variant 1) | marketed; later commercially discontinued | PDB 2HIR = ChEMBL hirudin record | PDB 4HTC (thrombin); a hirudin variant differing at 5 of 61 resolved positions |
| Ecallantide (engineered Kunitz domain) | marketed; anaphylaxis warning on its label | INN (CHEMBL1201837) | none |
| Caplacizumab, bivalent | marketed | INN (CHEMBL2109624) | none |
| Caplacizumab, one single domain | domain of the above | PDB 7EOW = INN unit | PDB 7EOW (von Willebrand factor A1) |
| Ozoralizumab, trivalent single-domain | marketed (Japan) | INN (CHEMBL1743054) | none |
| Vobarilizumab, bispecific single-domain | stopped after phase 2 | INN (CHEMBL3833343) | none |
| Brolucizumab, single-chain Fv | marketed; post-marketing immunogenicity and retinal-vasculitis signal | INN (CHEMBL3707357) | none |
| KN035 single-domain antibody | binding domain of envafolimab (approved in China) | PDB 5JDS, tags removed | PDB 5JDS (PD-L1) |
| Atezolizumab Fv (single-chain construct, as in section 1) | Fv of a marketed antibody | INN (CHEMBL3707227) = PDB 5X8L | PDB 5X8L (PD-L1) |
| Durvalumab Fv (construct) | Fv of a marketed antibody | INN (CHEMBL3301587) = PDB 5X8M | PDB 5X8M (PD-L1) |
| Avelumab Fv (construct) | Fv of a marketed antibody | PDB 5GRJ | PDB 5GRJ (PD-L1) |
| BMS-936559 Fv (construct) | Fv of an antibody that did not go beyond early-phase trials | PDB 5GGT | PDB 5GGT (PD-L1) |
| Neoleukin-2/15 (de novo interleukin-2 mimetic) | parent of a clinical candidate discontinued in phase 1 | PDB 6DG6, chain A | PDB 6DG5 (IL-2 receptor β and γ chains) |
| Taldefgrobep alfa, adnectin domain only | domain of an Fc fusion whose phase 3 missed its primary endpoint | INN (CHEMBL4297914), residues 244–340 | none |
| *Research (8)* | | | |
| DBL1_03, DBL2_02 (de novo PD-L1 binders) | research | PDB 7XYQ, 7XAD | same entries (PD-L1) |
| Top7 (de novo fold, not a binder) | research | PDB 1QYS | PDB 1QYS (none) |
| Anti-EGFR adnectin | research; class of a former clinical adnectin | PDB 3QWQ | PDB 3QWQ (EGFR) |
| Anti-HER2 DARPin H10-2-G | research; class of clinical DARPins | PDB 4HRN | PDB 4HRN (HER2 domain IV) |
| Consensus DARPin (unselected) | research | PDB 2QYJ | PDB 2QYJ (none) |
| Anti-HER2 affibody ZHER2:342 | research; lineage of a clinical imaging agent | PDB 3MZW | PDB 3MZW (HER2) |
| Anti-CTLA-4 anticalin | research | PDB 3BX7 | PDB 3BX7 (CTLA-4) |

Not size-matched and so left out of every range, though a reviewer may want them as context: the full heavy and light chains of atezolizumab and durvalumab, the full 340-residue taldefgrobep alfa chain (half of it an antibody constant region), and obligate-oligomer subunits such as designed nanoparticle components, whose free surface is an assembly interface.

### Descriptors

Computed with Biopython from the sequence and, where one exists, from a structure (Shrake–Rupley accessibility, 1.4 Å probe, protein heavy atoms only).

- **"Exposed"** means relative accessibility ≥ 0.20 in the binder alone.
- An **"interface residue"** loses at least 1 Å² when the partner is present.
- A **"surface region"** is, for each exposed residue of a class, the summed accessible surface of all exposed residues of that class whose Cβ lies within 10 Å of it, maximised over residues. It is a residue-level analogue of the spatial-aggregation-propensity neighbourhood sum, not a clustered patch.

The skill's `scripts/sequence_profile.py` reproduces every sequence column; the structure columns need a solvent-accessibility library and a model of the complex.
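
The three structural definitions can be sketched once per-residue accessibilities are in hand. The `Residue` record, the toy coordinates and areas, and counting the central residue in its own sum are assumptions; the page does not say which maximum-accessibility table normalises the areas.

```python
from dataclasses import dataclass
from math import dist

HYDROPHOBIC = set("FILMVWY")  # alanine deliberately excluded


@dataclass
class Residue:  # hypothetical record
    aa: str
    cb: tuple          # Cβ coordinates, Å
    sasa_free: float   # accessible area in the binder alone, Å²
    sasa_bound: float  # accessible area with the partner present, Å²
    max_sasa: float    # reference maximum for this residue type, Å²


def exposed(r):
    return r.sasa_free / r.max_sasa >= 0.20


def in_interface(r):
    return r.sasa_free - r.sasa_bound >= 1.0


def largest_region(residues, members, radius=10.0):
    """Largest neighbourhood sum of exposed area for one residue class."""
    pool = [r for r in residues if r.aa in members and exposed(r)]
    sums = (sum(o.sasa_free for o in pool if dist(r.cb, o.cb) <= radius)
            for r in pool)  # each sum includes the central residue (assumed)
    return max(sums, default=0.0)


# Invented residues for illustration.
TOY = [
    Residue("L", (0, 0, 0), 80.0, 10.0, 200.0),   # exposed, in the interface
    Residue("F", (6, 0, 0), 60.0, 60.0, 240.0),   # exposed, near the Leu
    Residue("V", (20, 0, 0), 50.0, 50.0, 170.0),  # exposed, isolated
    Residue("I", (3, 0, 0), 10.0, 10.0, 200.0),   # buried, so ignored
]
unbound = largest_region(TOY, HYDROPHOBIC)
outside = largest_region([r for r in TOY if not in_interface(r)], HYDROPHOBIC)
print(unbound, outside)  # 140.0 60.0
```

The same function gives the charged regions when called with `set("KR")` or `set("DE")`.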

| Group | Descriptors |
|---|---|
| Charge | isoelectric point (pI); net charge at pH 7.4; fraction of charged residues (D, E, K, R); largest positive (K, R) and negative (D, E) surface regions; extreme net charge over any 10-residue window; longest charged run |
| Sequence hydrophobicity | GRAVY (mean Kyte–Doolittle hydropathy); longest run of A/F/I/L/M/V/W/Y; highest mean hydropathy over any 7-residue window; number of 7-residue windows with mean ≥ 1.5; aromatic fraction (F, W, Y) |
| Hydrophobic surface | share of the unbound surface carried by F/I/L/M/V/W/Y residues (alanine deliberately excluded); largest hydrophobic surface region, unbound, and the same with interface residues removed; hydrophobic share of the surface left exposed in the complex |
| Chemical liabilities | counts of Asn-Gly, Asn-Ser, Asp-Gly, Asp-Ser, Asp-Pro, N-X-S/T sequons and N-terminal Gln, and their total; Asn-Gly/Asn-Ser/Asp-Gly/Asp-Ser sites that are exposed, and that sit in the interface; Met and Trp exposed, and in the interface; cysteine count and cysteines unpaired in the structure |
| Size and interface | length; molecular weight; surface buried in the interface, binder side |
| Other | lysine count; absorbance at 280 nm of a 1 mg/ml solution from Trp and Tyr content (zero means not measurable); helix-favouring residue share; instability index (shown because it is asked for, not because it discriminates) |
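
Several of the sequence descriptors reduce to windows, runs and motif counts. The following is a standard-library sketch, not `scripts/sequence_profile.py`. Excluding Pro at the X of a sequon, counting window charge as K/R minus D/E with His ignored, the key names and the test sequence are assumptions.

```python
import re

# Kyte-Doolittle hydropathy scale.
KD = {"A": 1.8, "R": -4.5, "N": -3.5, "D": -3.5, "C": 2.5, "Q": -3.5,
      "E": -3.5, "G": -0.4, "H": -3.2, "I": 4.5, "L": 3.8, "K": -3.9,
      "M": 1.9, "F": 2.8, "P": -1.6, "S": -0.8, "T": -0.7, "W": -0.9,
      "Y": -1.3, "V": 4.2}
CHARGE = {"K": 1, "R": 1, "D": -1, "E": -1}  # His ignored (assumed)


def window_sums(values, size):
    return [sum(values[i:i + size]) for i in range(len(values) - size + 1)]


def longest_run(seq, members):
    return max((len(run) for run in re.findall(f"[{members}]+", seq)), default=0)


def liabilities(seq):
    counts = {motif: seq.count(motif) for motif in ("NG", "NS", "DG", "DS", "DP")}
    # The lookahead counts overlapping sequons; X = Pro is excluded (assumed).
    counts["sequon"] = len(re.findall(r"(?=N[^P][ST])", seq))
    counts["N-terminal Q"] = int(seq.startswith("Q"))
    return counts


def profile(seq):
    """Sequence-only descriptors; expects at least 10 standard residues."""
    hydropathy = [KD[aa] for aa in seq]
    means7 = [total / 7 for total in window_sums(hydropathy, 7)]
    charges10 = window_sums([CHARGE.get(aa, 0) for aa in seq], 10)
    return {
        "gravy": sum(hydropathy) / len(seq),
        "max_7mer": max(means7),
        "hydrophobic_7mers": sum(m >= 1.5 for m in means7),
        "hydrophobic_run": longest_run(seq, "AFILMVWY"),
        "charged_fraction": sum(aa in CHARGE for aa in seq) / len(seq),
        "charged_run": longest_run(seq, "DEKR"),
        "extreme_10mer_charge": max(charges10, key=abs),
        "liability_total": sum(liabilities(seq).values()),
    }


demo = profile("QDGKNASELLAVLLAEEKRK")  # invented sequence
print(demo["hydrophobic_run"], demo["charged_run"], demo["liability_total"])  # 7 5 3
```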

**Structures are not like for like with a design's.** Reference structure columns come from experimental structures, which lack disordered loops and termini (a median 6% of each sequence unresolved) and so read slightly more hydrophobic than complete models; a design's come from a predicted complex. Eighteen of the 24 references have a structure and 15 a partner chain; antibody Fab chains were cut to the Fv. Say which is which whenever the two sit in one table.

### Reference ranges

| Descriptor | n (all 24 references) | Range (all 24 references) | n (16 marketed or clinical) | Range (16 marketed or clinical) |
|---|---|---|---|---|
| Length (residues) | 24 | 58 to 363 | 16 | 58 to 363 |
| Molecular weight (kDa) | 24 | 6.5 to 38.4 | 16 | 6.5 to 38.4 |
| Isoelectric point | 24 | 4.04 to 9.24 | 16 | 4.04 to 9.24 |
| Net charge at pH 7.4 | 24 | −12.2 to 5.54 | 16 | −9.59 to 5.54 |
| Fraction of charged residues | 24 | 0.13 to 0.34 | 16 | 0.13 to 0.34 |
| Longest charged run | 24 | 2 to 5 | 16 | 2 to 5 |
| Largest positive region (Å²) | 18 | 145 to 687 | 10 | 214 to 445 |
| Largest negative region (Å²) | 18 | 172 to 582 | 10 | 173 to 582 |
| GRAVY | 24 | −0.90 to 0.04 | 16 | −0.77 to −0.11 |
| Longest hydrophobic run | 24 | 3 to 6 | 16 | 3 to 6 |
| Highest 7-residue hydropathy | 24 | 1.11 to 2.74 | 16 | 1.11 to 2.74 |
| Hydrophobic 7-residue windows (count) | 24 | 0 to 12 | 16 | 0 to 11 |
| Aromatic fraction (F, W, Y) | 24 | 0.032 to 0.150 | 16 | 0.046 to 0.150 |
| Absorbance at 280 nm, 1 mg/ml | 24 | 0.23 to 2.33 | 16 | 0.43 to 2.33 |
| Hydrophobic share of unbound surface | 18 | 0.151 to 0.271 | 10 | 0.151 to 0.234 |
| Largest hydrophobic region outside the interface (Å²) | 15 | 53 to 353 | 9 | 102 to 283 |
| Hydrophobic share of bound surface | 15 | 0.10 to 0.23 | 9 | 0.12 to 0.18 |
| Interface buried on the binder side (Å²) | 15 | 572 to 1,744 | 9 | 590 to 1,744 |
| Liability motifs, total | 24 | 0 to 9 | 16 | 0 to 9 |
| Helix-favouring residue share | 24 | 0.167 to 0.500 | 16 | 0.192 to 0.500 |
| Instability index | 24 | 7.5 to 65.1 | 16 | 11.5 to 65.1 |
| Lysine count | 24 | 2 to 14 | 16 | 2 to 11 |
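
A minimal sketch of placing one design beside these ranges, using five rows of the marketed-or-clinical column. The ranges are the table's; the design's values and the function names are invented. It reports a position and the provenance of structure rows, and deliberately has no pass or fail.

```python
# (low, high, needs a structure), from the 16 marketed or clinical references.
RANGES = {
    "Fraction of charged residues": (0.13, 0.34, False),
    "Largest negative region (Å²)": (173, 582, True),
    "GRAVY": (-0.77, -0.11, False),
    "Absorbance at 280 nm, 1 mg/ml": (0.43, 2.33, False),
    "Liability motifs, total": (0, 9, False),
}


def position(value, low, high):
    if value < low:
        return "below"
    return "above" if value > high else "inside"


def read_against(design):
    """Return {descriptor: (position, provenance note)} for one design."""
    report = {}
    for name, value in design.items():
        low, high, structural = RANGES[name]
        note = "predicted vs experimental" if structural else "sequence"
        report[name] = (position(value, low, high), note)
    return report


# Hypothetical design values, not from any run.
report = read_against({
    "Fraction of charged residues": 0.30,
    "Largest negative region (Å²)": 640,
    "GRAVY": 0.10,
    "Absorbance at 280 nm, 1 mg/ml": 0.0,
    "Liability motifs, total": 1,
})
for name, (where, note) in report.items():
    print(f"{name}: {where} ({note})")
```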

### Reading a dossier against it

- **"Outside" is a prompt to look, not a verdict**, and on several rows outside is the favourable side (less hydrophobic surface, fewer liabilities). Sixteen survivors validate no threshold.
- **Charge.** Nine of the ten antibody-derived references are basic (pI 7.9–9.2; brolucizumab, 4.9, is the exception), while anakinra, ecallantide, desirudin and every de novo or scaffold reference are acidic (4.04–6.75). A helical de novo panel will usually sit with the acidic group; what deserves a look is a design beyond every reference on fraction of charged residues or on the size of a charged surface region, since large charged patches are a recognised non-specificity and clearance flag for antibodies and are untested for this format.
- **Absorbance at 280 nm.** Every reference has at least one Trp or Tyr (the weakest, the anti-HER2 DARPin, absorbs 0.23 at 1 mg/ml). De novo helical designs often have neither, and then routine A280 concentration measurement does not work. The gap is trivial to fix at round one and a nuisance to discover at expression.
- **Labile Asn/Asp motifs in the interface.** Across the 15 references with a complex structure, 4 of their 31 Asn-Gly, Asn-Ser, Asp-Gly and Asp-Ser sites (13%) sit in the binding interface. A design that puts such a site in its predicted interface has a modification risk that touches binding; those are the sites to stress-test first, or to design out while it is cheap.
- **Sequence hydrophobicity and alanine.** The Kyte–Doolittle scale counts alanine as hydrophobic; the surface measures above do not. Helical de novo designs are often alanine-rich, so a design can exceed every reference on GRAVY or on the 7-residue window while sitting inside the range on hydrophobic surface. Report both, say which residues drive the sequence number, and let a solubility assay or a dedicated aggregation predictor settle it.
- **Instability index** exceeds its textbook cut-off of 40 for ten of the sixteen marketed or clinical references. Show it because reviewers ask; do not act on it.
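
The absorbance and alanine points are both short arithmetic. This sketch assumes the commonly used extinction coefficients (5,500 per Trp and 1,490 per Tyr, in M⁻¹ cm⁻¹), a 1 cm path and no cystine term; the function names, sequences and masses are invented.

```python
from collections import Counter

# Kyte-Doolittle hydropathy scale.
KD = {"A": 1.8, "R": -4.5, "N": -3.5, "D": -3.5, "C": 2.5, "Q": -3.5,
      "E": -3.5, "G": -0.4, "H": -3.2, "I": 4.5, "L": 3.8, "K": -3.9,
      "M": 1.9, "F": 2.8, "P": -1.6, "S": -0.8, "T": -0.7, "W": -0.9,
      "Y": -1.3, "V": 4.2}


def a280_1mg_ml(seq, mass_da):
    """Molar extinction divided by mass; zero means not measurable at 280 nm."""
    extinction = 5500 * seq.count("W") + 1490 * seq.count("Y")  # assumed values
    return extinction / mass_da


def gravy_drivers(seq):
    """Each residue type's contribution to GRAVY; the values sum to GRAVY."""
    return {aa: n * KD[aa] / len(seq) for aa, n in Counter(seq).items()}


helix = "AAEALKAAAE"  # invented alanine-rich stretch
drivers = gravy_drivers(helix)
print(round(sum(drivers.values()), 2), round(drivers["A"], 2))  # 0.37 1.08
print(a280_1mg_ml(helix, 945.0))  # 0.0
```

The stretch exceeds the highest reference GRAVY (0.04) on alanine alone, although only one of its ten residues belongs to the F/I/L/M/V/W/Y set that the surface measures count.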

> **What this comparison cannot say.** It places a design inside the range of computed descriptors spanned by small proteins that reached patients, or flags where it sits outside. Sixteen survivors validate no threshold, and there is no validated computational developability rule set for de novo miniproteins. De novo designs look clean on liabilities and charge balance partly by construction; that is real, and it is not "more developable than anakinra". Solubility, expression, aggregation, stability and protease resistance are measured properties: descriptors flag risks and cannot clear them. Pharmacokinetics at this size is set by format, not sequence (an unmodified protein this small is filtered by the kidney within hours, and half-life comes from an Fc, an albumin binder or a polymer), so no pharmacokinetic property is predicted. Immunogenicity has a computable part (T-cell epitope content, aggregation) that is not computed here, and decisive parts (impurities, route, target biology, pre-existing antibodies) that are not computable. A design's surface numbers come from a predicted complex; the references' come from experimental structures.

**Not computed here, and why.**

- Dedicated aggregation and solubility predictors (Aggrescan3D, NetSolP, CamSol and TANGO) carry terms a customer must check before sending proprietary sequences (CamSol is a web server whose terms exclude them; TANGO carries an academic licence); the sequence-window heuristic stands in until they are in your `TOOLS.md`.
- T-cell epitope load (NetMHCIIpan, academic licence).
- Protease-site exposure and anything needing secondary-structure assignment; designability and inverse-folding likelihoods.
- A calibration of any descriptor against measured expression or solubility: public datasets of laboratory-tested de novo designs exist (Proteinbase is one) and a customer with the right to use one could compute it (check the dataset's terms for your use first); none is reproduced here.
- Anything pharmacokinetic, for the reason in the box.

## 3. How this maps onto the binder-gauntlet skill

The guide ships the `binder-gauntlet` skill and tells Claude to run its cheap checks at every selection round, not only at the end. Section 1 is the skill's **Part A3, controls through the identical protocol**, at larger scale than a session would afford; one A3 item, a decoy *target* of PD-L1's fold class, is not covered here. Section 2 is the reference half of its **Part B, developability profile**, against which the skill reports a design's own numbers, as its Principle 4 asks. It covers B1 liabilities with exposure and interface membership, B2 charge, B3 hydrophobic surface by face, the heuristic half of B4 and the A280 and host notes of B8; B5–B7 and B9 need tools this page does not assume. Three items in "Reading a dossier against it" recur in helical de novo panels: no Trp or Tyr, labile Asn/Asp motifs in the interface, and alanine-heavy stretches that read hydrophobic on sequence scales. Each costs a redesign when found at the end and nothing when found at round one, which is why the guide puts them inside the loop.

## 4. Reproducing this on your own target

- For section 1, swap in your target's sequences: its natural partner from a deposited complex, any public engineered binder, known binders in whatever formats exist (antibodies made single-chain the same way, labelled as your construction), a shuffle, two or three unrelated folded proteins of similar size, and same-format binders of *other* targets as decoys.
- Run them through the screen your session used for its panel, unchanged — programs, settings, construct, alignment, seeds, best-of-n rule — and report per program and combined beside your panel's range, in the Part 3 table format. The 26 public sequences of section 1 took under an hour on one data-centre GPU.
- For section 2, keep the panel above if your designs are small proteins, or pick reference proteins of your own modality and size with public sequences (INN records in ChEMBL; deposited structures with the partner where they exist); run the skill's Part B on them and on your designs, and report ranges side by side, saying which structure columns are predicted and which experimental.
- Keep the limits attached when the numbers travel: presumed negatives, constructs that are not marketed formats, survivors that validate no threshold, confidence that is not affinity.
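
One way to keep the protocol identical is to generate the panel's and the controls' jobs from a single frozen settings object. In this sketch the `Protocol` fields, program labels, function names and sequences are hypothetical; it builds the job list and the shuffle control, and does not call any predictor.

```python
import random
from dataclasses import dataclass
from itertools import product


@dataclass(frozen=True)
class Protocol:  # hypothetical; one instance serves panel and controls alike
    target: str
    programs: tuple
    seeds: tuple


def shuffled(seq, seed=0):
    """Composition-matched negative: same residues, random order."""
    letters = list(seq)
    random.Random(seed).shuffle(letters)
    return "".join(letters)


def build_jobs(entries, protocol):
    """entries: (name, role, sequence) tuples; one job per program and seed."""
    return [
        {"name": name, "role": role, "binder": seq, "target": protocol.target,
         "program": program, "seed": seed}
        for (name, role, seq), program, seed
        in product(entries, protocol.programs, protocol.seeds)
    ]


protocol = Protocol("TARGETSEQ", ("fast", "full", "third"), (1, 2, 3, 4, 5))
partner = "ACDEFGHIKLMNPQRSTVWY"  # placeholder for the natural partner
entries = [
    ("natural partner", "anchor: binder", partner),
    ("shuffled partner", "anchor: negative", shuffled(partner)),
]
jobs = build_jobs(entries, protocol)
print(len(jobs))  # 30
```

At three programs and five seeds each sequence costs 15 predictions, so a set of 26 comes to 390.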
