# Step catalogue — what runs, in what shape

The design-and-screen loop in the [guide](README.md) breaks into the steps below. On a GPU machine (Route A), each GPU step is one tool run in the working folder; on a cluster (Route B), it is one batch job, as [`cluster/README.md`](cluster/README.md) describes. The CPU steps run wherever Claude Code runs. Commands are generic on purpose: your `TOOLS.md` records the exact invocation of each tool on *your* machine or in *your* image (start from [`TOOLS.md.example`](TOOLS.md.example)), and nothing here is a real flag of any tool. Paths are relative to the working folder (`/work` inside a cluster job). Keep every script you write for a step under `jobs/`, with its log beside it.
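
A minimal sketch of the script-and-log convention, assuming each step is a script that an interpreter can run from the working folder. The helper `run_step`, the `sh` default and the `.log` suffix are hypothetical choices, not part of any tool.

```python
import subprocess
from pathlib import Path


def run_step(script, workdir=".", interpreter="sh"):
    """Hypothetical helper: run a jobs/ script and write its log beside it."""
    workdir = Path(workdir).resolve()
    script_path = workdir / script
    log_path = script_path.with_suffix(".log")  # assumed naming: same stem, .log
    with log_path.open("w") as log:
        result = subprocess.run(
            [interpreter, str(script_path)],
            cwd=workdir,  # relative paths in the script resolve against the working folder
            stdout=log,
            stderr=subprocess.STDOUT,  # errors go into the same log, in order
        )
    return result.returncode, log_path
```

Calling `run_step("jobs/predict.sh")` (a made-up script name) would leave its output in `jobs/predict.log`.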

Times are orders of magnitude for a first run: about thirty designs chosen from a few hundred candidates of 50–120 residues, against a single domain, on one data-centre GPU with 40 GB of memory or more. They depend on the tool, the build, the GPU and the sequence lengths, so time your own first small batch and plan from that, not from this page.
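
One way to plan from that first batch, sketched under the assumption that a run costs a fixed model-loading time plus a constant time per candidate. The function name and all the timings are invented for illustration.

```python
import math


def project_hours(load_s, timed_s, timed_n, total_n, batch_size):
    """Hypothetical helper: extrapolate one timed batch to the whole campaign."""
    # Assumption: time per candidate is constant (similar lengths, same seeds).
    per_candidate_s = (timed_s - load_s) / timed_n
    runs = math.ceil(total_n / batch_size)  # every run pays the loading time again
    return (runs * load_s + total_n * per_candidate_s) / 3600


# Invented timings: 10 candidates took 420 s, of which 120 s was model loading.
hours = project_hours(load_s=120, timed_s=420, timed_n=10, total_n=400, batch_size=100)
print(round(hours, 1))  # 3.5
```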

**Batching rule.** One tool run (or job) per tool per batch, never one per candidate: loading a model takes longer than scoring one more complex, and on a cluster every job also pays scheduling and image start-up. Batches of 50–200 candidates are a good unit. Two light steps that always follow each other (backbone generation then sequence design) can share one run as `step-one && step-two`.
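
A small sketch of the rule: split the candidate ids into batches, then build one command line per batch. The batch names and both helpers are hypothetical, and `step-one` and `step-two` stand in for whatever `TOOLS.md` records.

```python
import shlex


def make_batches(ids, size=100):
    """Hypothetical helper: map an assumed batch name to up to `size` ids."""
    starts = range(0, len(ids), size)
    return {f"batch{n:02d}": ids[s:s + size] for n, s in enumerate(starts, start=1)}


def chain(*commands):
    """Join commands with && so a later one runs only if the earlier one succeeded."""
    return " && ".join(shlex.join(command) for command in commands)


batches = make_batches([f"c{i}" for i in range(250)])
# Placeholder commands: one line per batch, never one per candidate.
lines = [chain(["step-one", name], ["step-two", name]) for name in batches]
print(lines[0])  # step-one batch01 && step-two batch01
```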

## 0. Target preparation — CPU

Inputs: the target FASTA, the public structures, the alignment if you built one (guide section 6). Claude Code trims the construct, picks the site and writes `target/README.md` with the residues chosen and why. On a cluster, `target/` and `TOOLS.md` are then copied onto the work volume. Output: `target/`.
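
Trimming shifts the residue numbering, so the site is worth recording in both schemes. A minimal sketch, assuming 1-based positions in the full-length sequence; the helpers, the table layout, the sequence and the reasons are all placeholders.

```python
def trim_target(sequence, first, last, site):
    """Hypothetical helper: cut residues first..last (1-based, inclusive)."""
    outside = [pos for pos in site if not first <= pos <= last]
    if outside:
        raise ValueError(f"site residues outside the construct: {outside}")
    construct = sequence[first - 1:last]
    # Map full-length numbering to construct numbering.
    return construct, {pos: pos - first + 1 for pos in site}


def site_table(sequence, site, renumbered):
    """Assumed layout for the residue table in target/README.md."""
    rows = ["| Full-length | Construct | Reason |", "| --- | --- | --- |"]
    for pos, reason in sorted(site.items()):
        rows.append(f"| {sequence[pos - 1]}{pos} | {renumbered[pos]} | {reason} |")
    return "\n".join(rows)


full = "MKTAYIAKQRQISFVKSHFSRQ"  # placeholder sequence, not a real target
site = {10: "placeholder reason", 14: "placeholder reason"}
construct, renumbered = trim_target(full, 5, 16, site)
print(site_table(full, site, renumbered))
```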

## 1. Backbone generation — GPU

Inputs: `target/`, the site residues, a length range. Command shape: the generator's own command line as `TOOLS.md` gives it, writing into `backbones/<batch>/`. Use at least two different generators across the campaign (for example RFdiffusion or a successor, BindCraft, PXDesign, BoltzGen, Proteina-Complexa, the ESM cookbook's gradient-guided design through ESMFold2, or another open generator you have installed). Some of these design the sequence as well, in which case step 2 is a redesign or is skipped for that batch. A generator that optimises each design against a structure predictor makes that predictor part of your objective: for example, BindCraft does this with AlphaFold2-multimer, the ESM cookbook recipe with ESMFold2, and mosaic with Boltz-2. Do not count that predictor as an independent check on that generator's designs, and hold back a different one for step 6. Output: one model per candidate backbone in complex with the target. Typical: minutes to tens of minutes per batch of 50–200; memory well inside a 40 GB card at these sizes.
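
The independence rule can be kept as a small lookup. In this sketch the three pairings are the ones named above; the helpers and the example lists are hypothetical, and a generator missing from the table is assumed not to optimise against any predictor, which you should check for each one you install.

```python
# Generator -> predictor it optimises against (pairings named in the text).
OPTIMISED_AGAINST = {
    "BindCraft": "AlphaFold2-multimer",
    "ESM cookbook": "ESMFold2",
    "mosaic": "Boltz-2",
}


def independent_checks(generator, installed):
    """Hypothetical helper: predictors that can check this generator's designs."""
    # Assumption: a generator absent from the table rules out no predictor.
    return [p for p in installed if p != OPTIMISED_AGAINST.get(generator)]


def holdout_candidates(generators, installed):
    """Hypothetical helper: predictors no generator in the campaign optimised against."""
    used = {OPTIMISED_AGAINST.get(g) for g in generators}
    return [p for p in installed if p not in used]


installed = ["ESMFold2", "AlphaFold2-multimer", "Boltz-2", "Chai-1"]  # example install
print(holdout_candidates(["BindCraft", "mosaic"], installed))  # ['ESMFold2', 'Chai-1']
```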

## 2. Sequence design — GPU, light

Inputs: `backbones/<batch>/`. Command shape: ProteinMPNN or SolubleMPNN (both available in the LigandMPNN code base) over the whole batch folder, with the target chain fixed and a few sequences per backbone, writing `sequences/<batch>.fasta` plus a table mapping each sequence id to its backbone. Typical: seconds to a few minutes per batch. Cheap enough to share a run with step 1.
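
A sketch of the bookkeeping after the design tool has run, assuming its output has already been read into a dictionary of binder sequences per backbone. The id scheme, the `.map.csv` file name, the column names and the helper are hypothetical.

```python
import csv
from pathlib import Path


def write_sequences(batch, designed, root="."):
    """Hypothetical helper: write the batch FASTA and the id-to-backbone table.

    `designed` maps a backbone name to its list of binder sequences.
    """
    folder = Path(root) / "sequences"
    folder.mkdir(parents=True, exist_ok=True)
    fasta_path = folder / f"{batch}.fasta"
    table_path = folder / f"{batch}.map.csv"  # assumed file name
    with fasta_path.open("w") as fasta, table_path.open("w", newline="") as table:
        writer = csv.writer(table)
        writer.writerow(["sequence_id", "backbone"])  # assumed column names
        for backbone, sequences in designed.items():
            for n, sequence in enumerate(sequences, start=1):
                sequence_id = f"{batch}_{backbone}_s{n}"  # assumed id scheme
                fasta.write(f">{sequence_id}\n{sequence}\n")
                writer.writerow([sequence_id, backbone])
    return fasta_path, table_path
```

Putting the batch name in the id keeps ids unique once the batches are merged, and the table is what lets step 4 pair each refold with its design model.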

## 3. Complex re-prediction — GPU, the bulk of the time

Inputs: `sequences/<batch>.fasta`, the target sequence (and its alignment for predictors that use one). Command shape: one predictor over one batch, each candidate as a two-chain complex with the target, *N* seeds, writing models and confidence files under `predictions/<predictor>/<batch>/`. Run two or three predictors that see the problem differently, chosen from whichever of ESMFold2, Protenix, AlphaFold2-multimer (through ColabFold), Boltz-2 and Chai-1 you have installed, and keep one more back for step 6. **One run per predictor per batch.** Typical: of the order of 10–60 seconds per complex per seed, so this step dominates the GPU time. Screen cheaply first (one fast predictor, one seed, the whole batch), then spend extra seeds and the slower predictors only on what survives. Memory: the alignment-based and diffusion-based predictors are the ones that need the larger cards and more host memory.
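
A rough sketch of why the cheap screen pays off. The candidate counts, seed counts, survival rate and per-complex times are assumptions picked from within the ranges on this page, `gpu_hours` is a hypothetical helper, and model loading is ignored.

```python
def gpu_hours(stages):
    """Hypothetical helper: each stage is (candidates, predictors, seeds, seconds)."""
    return sum(c * p * s * seconds for c, p, s, seconds in stages) / 3600


# Assumed numbers: 400 candidates, 3 predictors, 5 seeds, 30 s per complex per seed.
everything = gpu_hours([(400, 3, 5, 30)])

# Assumed screen: one fast predictor and one seed at 15 s; 80 candidates survive.
screened = gpu_hours([(400, 1, 1, 15), (80, 3, 5, 30)])

print(round(everything, 1), round(screened, 1))  # 50.0 11.7
```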

## 4. Scoring, pose agreement and clustering — CPU

Inputs: `predictions/`, `backbones/`. Command shape: an ipSAE script (the interface score of Dunbrack, 2025) over each prediction's aligned-error output; ipTM and interface pLDDT read from the predictors' own confidence files; DockQ or an interface RMSD between the design model and each refold (pose agreement); and an all-against-all TM-align or US-align of the binders for structural clusters. On a cluster, this runs in the utility pod, as a CPU-only job, or locally after copying the confidence files back. Output: `scores/<batch>.csv`, one row per candidate per predictor, merged into `designs.csv`. Typical: minutes.
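
The clustering method is left open here; one simple choice is single-linkage clustering with a union-find structure, sketched below. It assumes the all-against-all TM-scores are already parsed into one number per pair. The helper, the 0.6 cutoff and the scores are made up for illustration.

```python
def cluster(ids, tm_scores, cutoff=0.6):
    """Hypothetical helper: single-linkage clusters from pairwise TM-scores.

    The cutoff is an assumption; choose it from your own score distribution.
    """
    parent = {name: name for name in ids}

    def root(name):
        while parent[name] != name:
            parent[name] = parent[parent[name]]  # path halving
            name = parent[name]
        return name

    for (a, b), score in tm_scores.items():
        if score >= cutoff:
            parent[root(a)] = root(b)  # join the two clusters

    groups = {}
    for name in ids:
        groups.setdefault(root(name), []).append(name)
    return list(groups.values())


# Invented scores: a and c end up together only through b.
pairs = {("a", "b"): 0.8, ("b", "c"): 0.7, ("a", "c"): 0.4, ("a", "d"): 0.3}
print(cluster(["a", "b", "c", "d"], pairs))  # [['a', 'b', 'c'], ['d']]
```

TM-align reports one score normalised by each chain's length, so decide once which of the two you keep. Single linkage can chain dissimilar binders through an intermediate, as `a` and `c` show.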

## 5. In-loop checks from the binder-gauntlet skill — CPU, plus more of step 3

The [`binder-gauntlet`](SKILL.md) skill's cheap checks (sequence composition, similarity to the target and its known partners, liabilities, and the like) run on `designs.csv` in every selection round, wherever Claude Code runs, and cost no GPU time. The structural controls it asks for (the binder folded alone, a shuffled-sequence control, the natural partner as a positive reference) are further step-3 runs over small FASTA files; batch them together rather than giving each its own run.
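
A minimal sketch of collecting the three controls into one FASTA. It assumes the predictor accepts chains joined by `:` in a single record (check `TOOLS.md`, since input formats differ); the record names, helpers and sequences are placeholders, not the skill's own code.

```python
import random


def control_records(binders, target, partner, seed=0):
    """Hypothetical helper: all structural controls as name -> sequence records."""
    rng = random.Random(seed)  # fixed seed keeps the shuffles reproducible
    # Assumption: ":" separates the chains of a complex.
    records = {"positive_partner": f"{partner}:{target}"}
    for name, sequence in binders.items():
        records[f"{name}_alone"] = sequence
        # A permutation keeps length and composition but destroys the order.
        shuffled = "".join(rng.sample(list(sequence), len(sequence)))
        records[f"{name}_shuffled"] = f"{shuffled}:{target}"
    return records


def to_fasta(records):
    """Format the records as FASTA text, one line per sequence."""
    return "".join(f">{name}\n{sequence}\n" for name, sequence in records.items())


# Placeholder sequences, not real proteins.
records = control_records({"d1": "ACDEFGHIK"}, target="LMNPQ", partner="RSTVW")
print(to_fasta(records))
```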

## 6. Final pass with the held-out predictor — GPU

Inputs: the thirty or so selected designs as one FASTA. Command shape: the predictor you did *not* use in steps 3–5 (and that no generator in step 1 optimised against), with more seeds than the screen used, writing `predictions/final/`; then step 4 once more over that folder. One run. Typical: well under an hour at this size. Its numbers go into the report next to the screening numbers, with any disagreement between them stated, as the guide's section 9 asks.
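
One possible way to surface that disagreement is to compare ranks rather than raw values, on the assumption that scores from different predictors are not on the same scale. The helpers, the threshold and the scores below are hypothetical.

```python
def ranks(scores):
    """Rank 1 is the highest score; ties keep their input order."""
    ordered = sorted(scores, key=scores.get, reverse=True)
    return {name: position for position, name in enumerate(ordered, start=1)}


def rank_shifts(screen, final):
    """Hypothetical helper: a positive shift means the design fell in the final pass."""
    before, after = ranks(screen), ranks(final)
    return {name: after[name] - before[name] for name in screen}


# Invented scores, higher is better.
screen = {"d1": 0.80, "d2": 0.70, "d3": 0.60, "d4": 0.50}
final = {"d1": 0.30, "d2": 0.75, "d3": 0.65, "d4": 0.55}
shifts = rank_shifts(screen, final)
flagged = [name for name, shift in shifts.items() if abs(shift) >= 2]  # assumed threshold
print(flagged)  # ['d1']
```

Ranks miss a drop shared by every design, so keep the raw numbers in the report as well.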

## Parallelism

On one GPU, run one GPU step at a time and do CPU work (reading earlier results, the skill's checks, the report) while it runs. On a machine with several GPUs, or on a cluster, runs that do not read each other's output are independent: start several in the background (different batches, or different predictors over the same batch), up to the number of GPUs you have or your quota allows. On a cluster, submitting more than that only queues jobs as `Pending` while their deadlines tick.
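
For the multi-GPU machine, a sketch of capping concurrency at one run per card. It assumes NVIDIA GPUs and tools that respect `CUDA_VISIBLE_DEVICES`; `run_on_gpus` is a hypothetical helper, and the commands would come from `TOOLS.md`.

```python
import os
import queue
import subprocess
from concurrent.futures import ThreadPoolExecutor


def run_on_gpus(commands, gpu_ids):
    """Hypothetical helper: run independent commands, at most one per GPU at a time."""
    free = queue.Queue()
    for gpu in gpu_ids:
        free.put(gpu)

    def run(command):
        gpu = free.get()  # claim a card that no other run is using
        try:
            # Assumption: the tool honours CUDA_VISIBLE_DEVICES.
            env = {**os.environ, "CUDA_VISIBLE_DEVICES": str(gpu)}
            return subprocess.run(command, env=env).returncode
        finally:
            free.put(gpu)  # release the card even if the launch failed

    with ThreadPoolExecutor(max_workers=len(gpu_ids)) as pool:
        return list(pool.map(run, commands))  # exit codes, in input order
```

Threads are enough here because each one only waits on a child process.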
